We've built separate implementations for semantic search (using vector embeddings) and lexical search (using BM25). Now it's time to combine them into a single search pipeline that draws on the strengths of both.

The Multi-Index Architecture

Our VectorIndex and BM25Index classes have nearly identical APIs: each exposes an add_document() method and a search() method. This consistency makes it straightforward to wrap them together in a new class called Retriever.

[Figure: A user question goes to both semantic search (embeddings and a vector database) and lexical search, and the results are then merged.]

The Retriever acts as a coordinator: it forwards each user query to both indexes, collects their results, and merges them using a technique called reciprocal rank fusion (RRF).

Understanding Reciprocal Rank Fusion

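Merging results from different search methods isn't as simple as concatenating lists. Each method has its own scoring system, so a score from one index can't be compared directly with a score from the other. Reciprocal rank fusion avoids the problem by ignoring the raw scores and using only each result's position in its list.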

[Figure: Results ranked 1 to 3 from each index. VectorIndex scores: 0.234, 0.913, 1.327. BM25Index scores: 0.184, 0.414, 0.781.]
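
Here is a small sketch of why ranks are easier to combine than scores. It reuses the scores from the figure, but the chunk names and the to_ranks helper are hypothetical. Because the scores in both tables grow as the rank gets worse, the sketch assumes lower is better for both indexes.

```python
from typing import Dict, List, Tuple


# Hypothetical helper, for illustration only
def to_ranks(results: List[Tuple[str, float]], lower_is_better: bool) -> Dict[str, int]:
    """Replace each raw score with a 1-based position in the sorted list."""
    ordered = sorted(results, key=lambda pair: pair[1], reverse=not lower_is_better)
    return {doc: rank for rank, (doc, _) in enumerate(ordered, start=1)}


# Chunk names are made up; assumption: lower scores are better in both lists
vector_results = [("chunk_a", 0.234), ("chunk_b", 0.913), ("chunk_c", 1.327)]
bm25_results = [("chunk_c", 0.184), ("chunk_a", 0.414), ("chunk_b", 0.781)]

vector_ranks = to_ranks(vector_results, lower_is_better=True)
bm25_ranks = to_ranks(bm25_results, lower_is_better=True)

# Multiplying one index's scores by 100 changes the scale but not the order
rescaled = [(doc, score * 100) for doc, score in bm25_results]
rescaled_ranks = to_ranks(rescaled, lower_is_better=True)

print(vector_ranks)                  # {'chunk_a': 1, 'chunk_b': 2, 'chunk_c': 3}
print(bm25_ranks)                    # {'chunk_c': 1, 'chunk_a': 2, 'chunk_b': 3}
print(rescaled_ranks == bm25_ranks)  # True
```

For an index where higher scores are better, we would pass lower_is_better=False. Once everything is a rank, neither the scale nor the direction of the original scores matters.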

Let's walk through an example. Say we search for information about "INC-2023-Q4-011" and get these results:

  • VectorIndex returns: Section 2 (rank 1), Section 7 (rank 2), Section 6 (rank 3)
  • BM25Index returns: Section 6 (rank 1), Section 2 (rank 2), Section 7 (rank 3)

[Figure: The ranked chunk lists from VectorIndex and BM25Index merge into one table that gives each text chunk its rank from both indexes.]

We combine these into a single table showing each text chunk's rank from both indexes, then apply the RRF formula:

RRF_score(d) = Σ(1 / (k + rank_i(d)))

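Here the sum runs over all rankings i, rank_i(d) is the rank of document d in the i-th ranking (starting at 1), and k is a constant (often 60, but we'll use 1 to keep the numbers easy to read). A ranking that doesn't contain d adds nothing to its score.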
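
One way to get a feel for k is to compare what rank 1 and rank 2 contribute within a single ranking. This is a quick calculation from the formula, using only the two values of k mentioned here:

$$
\frac{1/(k+1)}{1/(k+2)} = \frac{k+2}{k+1}, \qquad
k = 1:\ \frac{3}{2} = 1.5, \qquad
k = 60:\ \frac{62}{61} \approx 1.016
$$

With k = 1, first place is worth 50% more than second place. With k = 60 the gap shrinks to under 2%, so appearing in several rankings tends to matter more than topping any one of them.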

[Figure: Table of each chunk's vector rank, BM25 rank, and RRF score; a higher score means a more relevant chunk.]

For our example, with k = 1 (vector term first, BM25 term second):

  • Section 2: 1.0/(1+1) + 1.0/(1+2) ≈ 0.833
  • Section 7: 1.0/(1+2) + 1.0/(1+3) ≈ 0.583
  • Section 6: 1.0/(1+3) + 1.0/(1+1) = 0.75

[Figure: Table of the three text chunks with their vector rank, BM25 rank, RRF score, and final rank; a higher score means more relevant.]

The final ranking is Section 2 (0.833), Section 6 (0.75), Section 7 (0.583). This makes intuitive sense: Section 2 placed first in one index and second in the other, so it rises to the top.
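
The same arithmetic can be sketched in a few lines of Python. The function name rrf is hypothetical, and the sketch assumes each ranking is a list of section names ordered from best to worst.

```python
from collections import defaultdict
from typing import Dict, List, Tuple


# Hypothetical helper; assumes each ranking is ordered best match first
def rrf(rankings: List[List[str]], k: int = 60) -> List[Tuple[str, float]]:
    scores: Dict[str, float] = defaultdict(float)
    for ranking in rankings:
        # start=1 because the formula uses 1-based ranks
        for rank, doc in enumerate(ranking, start=1):
            scores[doc] += 1.0 / (k + rank)
    # Highest fused score first
    return sorted(scores.items(), key=lambda item: item[1], reverse=True)


vector_ranking = ["Section 2", "Section 7", "Section 6"]
bm25_ranking = ["Section 6", "Section 2", "Section 7"]

fused = rrf([vector_ranking, bm25_ranking], k=1)
for doc, score in fused:
    print(f"{doc}: {score:.3f}")
# Section 2: 0.833
# Section 6: 0.750
# Section 7: 0.583
```

Running it with the default k = 60 gives the same order for these two lists, with the scores much closer together.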

Implementation Details

The Retriever class wraps multiple search indexes and provides a unified interface:

python
class Retriever:
    def __init__(self, *indexes: SearchIndex):
        if len(indexes) == 0:
            raise ValueError("At least one index must be provided")
        self._indexes = list(indexes)
    
    def add_document(self, document: Dict[str, Any]):
        for index in self._indexes:
            index.add_document(document)
    
    def search(self, query_text: str, k: int = 1, k_rrf: int = 60):
        # Get results from all indexes
        all_results = []
        for idx, results in enumerate(all_results):
            for rank, (doc, _) in enumerate(results):
                # Track document ranks across indexes
                # Apply RRF scoring formula
        # Return merged and sorted results

The key insight is that the Retriever depends only on add_document() and search(). As long as each implementation keeps that API, we can combine them without coupling the Retriever to how any of them works internally.
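
To see what that loose coupling can look like, here is a sketch using Python's typing.Protocol, where a class qualifies as an index by having the right methods rather than by inheriting from a base class. The method signatures are assumptions, and FixedOrderIndex and AddOnlyStore are hypothetical classes made up for illustration.

```python
from typing import Any, Dict, List, Protocol, Tuple, runtime_checkable


@runtime_checkable
class SearchIndex(Protocol):
    # Assumed signatures for the shared API
    def add_document(self, document: Dict[str, Any]) -> None: ...
    def search(self, query: str, k: int = 1) -> List[Tuple[Dict[str, Any], float]]: ...


class FixedOrderIndex:
    """Hypothetical test stub: ignores the query and returns insertion order."""

    def __init__(self) -> None:
        self._docs: List[Dict[str, Any]] = []

    def add_document(self, document: Dict[str, Any]) -> None:
        self._docs.append(document)

    def search(self, query: str, k: int = 1) -> List[Tuple[Dict[str, Any], float]]:
        return [(doc, 0.0) for doc in self._docs[:k]]


class AddOnlyStore:
    """Hypothetical class with no search() method."""

    def add_document(self, document: Dict[str, Any]) -> None:
        pass


print(isinstance(FixedOrderIndex(), SearchIndex))  # True
print(isinstance(AddOnlyStore(), SearchIndex))     # False
```

The isinstance check only confirms that the methods exist; matching their signatures is left to a static type checker. A stub with a predictable order like this one can be handy for testing the fusion logic without computing any embeddings.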

Testing the Hybrid Approach

Remember our earlier problem, where the vector-only search for "what happened with INC-2023-Q4-011?" returned unexpected results? The cybersecurity incident (Section 10) came first, but financial analysis (Section 3) came second, ahead of the more relevant software engineering section.

With our hybrid retriever, we now get much better results:

  • Section 10: Cybersecurity Analysis - Incident Response Report (most relevant)
  • Section 2: Software Engineering - Project Phoenix Stability Enhancements (second most relevant)
  • Section 5: Legal Developments (third)

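The software engineering section now takes second place, and the financial analysis drops out of the top three. This shows how combining semantic and lexical search can cover weaknesses that either approach has on its own.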
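
A rough calculation suggests how fusion could produce a swap like this. Section 3's vector rank of 2 comes from the earlier result; the other ranks are hypothetical. Assume Section 3 is missing from the BM25 results, Section 2 is ranked 3 by the vector index and 2 by BM25, and k = 60:

$$
\begin{aligned}
\text{Section 3:}\quad & \frac{1}{60+2} \approx 0.0161 \\
\text{Section 2:}\quad & \frac{1}{60+3} + \frac{1}{60+2} \approx 0.0320
\end{aligned}
$$

Under these assumed ranks, support from a second index outweighs a one-place lead in the first.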

Extensibility

[Figure: Retriever diagram. A user question goes to VectorIndex and BM25Index, whose results merge, alongside a placeholder ???Index.]

This architecture is also easy to extend. Since all indexes implement the same SearchIndex protocol, with its add_document() and search() methods, you can add new search methods without changing the Retriever.

[Figure: Retriever wrapping VectorIndex and BM25Index. The question about INC-2023-Q4-011 goes to both, and their results are merged.]

Want to add a keyword-based index? A graph-based search? A specialized domain index? Implement the same interface, pass an instance to the Retriever's constructor, and its results join the fusion process.
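
As one possible domain index, here is a sketch that matches only incident identifiers shaped like INC-2023-Q4-011. The IdentifierIndex class, the regular expression, the "content" key, and the sample documents are all assumptions made for illustration.

```python
import re
from typing import Any, Dict, List, Tuple

# Assumed identifier shape, modeled on INC-2023-Q4-011
ID_PATTERN = re.compile(r"[A-Z]+-\d{4}-Q\d-\d+")


class IdentifierIndex:
    """Hypothetical index that ranks documents by exact identifier mentions."""

    def __init__(self) -> None:
        self._docs: List[Dict[str, Any]] = []

    def add_document(self, document: Dict[str, Any]) -> None:
        self._docs.append(document)

    def search(self, query: str, k: int = 1) -> List[Tuple[Dict[str, Any], float]]:
        wanted = set(ID_PATTERN.findall(query))
        hits = []
        for doc in self._docs:
            # Assumption: the chunk text is stored under the "content" key
            found = ID_PATTERN.findall(doc["content"])
            count = sum(1 for identifier in found if identifier in wanted)
            if count:
                hits.append((doc, float(count)))
        # Most mentions first, so list position can serve as the rank
        hits.sort(key=lambda pair: pair[1], reverse=True)
        return hits[:k]


# Made-up sample documents
index = IdentifierIndex()
index.add_document({"content": "A patch was released after INC-2023-Q4-011."})
index.add_document({"content": "Quarterly revenue summary."})
index.add_document({"content": "INC-2023-Q4-011 timeline. INC-2023-Q4-011 is closed."})

results = index.search("what happened with INC-2023-Q4-011?", k=3)
print([score for _, score in results])  # [2.0, 1.0]
```

An instance would go into the Retriever constructor alongside the vector and BM25 indexes. When a query contains no identifier, this index returns an empty list, so it has no effect on the fused ranking.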

This modular approach keeps each search implementation focused and testable while providing a clean way to combine their strengths in the final system.