A typical prompt evaluation workflow follows five steps that help you improve your prompts systematically through objective measurement. You can assemble these workflows in many ways, and both open source and paid tools exist to help, but understanding the core process lets you start small and scale up as needed.

[Figure: The five steps of the prompt eval workflow, from drafting a prompt to changing the prompt and repeating, described below.]

Step 1: Draft a Prompt

Start by writing an initial prompt that you want to improve. For this example, we'll use a simple prompt:

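```python
# Sample input; the f-string needs `question` defined before it runs
question = "What's 2+2?"

prompt = f"""
Please answer the user's question:

{question}
"""
```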

[Figure: The initial prompt draft shown above, with a note that we will not know if it is effective until we evaluate it objectively.]

This basic prompt will serve as our baseline for testing and improvement.
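
An f-string is evaluated once, at the moment Python reaches it, so reusing the baseline across many questions is easier if the template lives inside a function. Here is a minimal sketch; the name build_prompt is a hypothetical helper chosen for illustration.

```python
def build_prompt(question: str) -> str:
    """Hypothetical helper: fill the baseline template with one question."""
    # The f-string is re-evaluated on every call, so each question
    # produces its own complete prompt.
    return f"""
Please answer the user's question:

{question}
"""


prompt = build_prompt("What's 2+2?")
print(prompt)
```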

Step 2: Create an Eval Dataset

Your evaluation dataset contains sample inputs that represent the questions or requests your prompt will handle in production. Each record supplies a question to interpolate into the {question} placeholder of your prompt template.

[Figure: The eval workflow at the "Create an Eval Dataset" step, with a "Question" column holding the three questions listed below.]

For this example, our dataset includes three questions:

  • "What's 2+2?"
  • "How do I make oatmeal?"
  • "How far away is the Moon?"

In real-world evaluations, you might have tens, hundreds, or even thousands of records. You can assemble these datasets by hand or use Claude to generate them for you.
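
One way to represent such a dataset is a list of records that you can serialize and reload unchanged. This sketch assumes JSON as the storage format and a field named "question"; both are illustrative choices rather than requirements of the workflow.

```python
import json

# Assumption: one dict per record, with a "question" field.
dataset = [
    {"question": "What's 2+2?"},
    {"question": "How do I make oatmeal?"},
    {"question": "How far away is the Moon?"},
]

# Serialize to a JSON string, which could be written to a file.
serialized = json.dumps(dataset, indent=2)

# Reload it to get the same records back for a later run.
loaded = json.loads(serialized)
print(len(loaded))  # 3
```

Storing the dataset separately from the prompt means every prompt version is tested against exactly the same inputs.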

Step 3: Feed Through Claude

Merge each question from your dataset into the prompt template to create a complete prompt, then send each prompt to Claude and record the response.

[Figure: A prompt with a question placeholder, three test questions such as "What's 2+2?", and Claude's replies such as "2 + 2 = 4".]

For example, the first question becomes:

    Please answer the user's question:

    What's 2+2?

Claude might respond with "2 + 2 = 4" for the math question, provide oatmeal cooking instructions for the second question, and give the distance to the Moon for the third.
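
This step can be sketched as a loop that fills the template and collects the replies. The helpers ask_claude, run_prompts, and fake_ask are hypothetical names. The real call assumes the Anthropic Python SDK, an API key in the ANTHROPIC_API_KEY environment variable, and an arbitrary max_tokens of 1024; the demo at the bottom uses a stub instead, so it runs offline.

```python
from typing import Callable

TEMPLATE = """
Please answer the user's question:

{question}
"""


def ask_claude(prompt: str, model: str) -> str:
    """Hypothetical helper: send one prompt to Claude and return its text."""
    import anthropic  # imported here so the offline demo runs without the SDK

    client = anthropic.Anthropic()  # reads ANTHROPIC_API_KEY from the environment
    message = client.messages.create(
        model=model,
        max_tokens=1024,  # assumption: enough room for these short answers
        messages=[{"role": "user", "content": prompt}],
    )
    # Read the reply by block type: the first block isn't always the answer.
    return "".join(block.text for block in message.content if block.type == "text")


def run_prompts(
    template: str, questions: list[str], ask: Callable[[str], str]
) -> list[dict[str, str]]:
    """Hypothetical helper: pair each question with the reply to its prompt."""
    results = []
    for question in questions:
        prompt = template.format(question=question)
        results.append({"question": question, "answer": ask(prompt)})
    return results


def fake_ask(prompt: str) -> str:
    """Stub standing in for Claude: echoes the last line of the prompt."""
    return "stub answer to: " + prompt.strip().splitlines()[-1]


questions = ["What's 2+2?", "How do I make oatmeal?", "How far away is the Moon?"]
results = run_prompts(TEMPLATE, questions, fake_ask)
print(results[0]["answer"])  # stub answer to: What's 2+2?
```

To get real responses, replace fake_ask with a one-argument function, such as a lambda, that calls ask_claude with the model ID you want to test.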

Step 4: Feed Through a Grader

The grader evaluates each response by examining both the original question and Claude's answer. It turns that judgment into a numeric score you can compare across runs, typically on a scale from 1 to 10, where 10 is a perfect answer and lower scores indicate room for improvement.

[Figure: The grader stage of the eval pipeline, where the three question and answer pairs go into a grader and are scored 10, 4, and 9.]
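
A grader can be built in several ways. The sketch below assumes a model-based grader, where a second model call rates the answer and the reply is parsed into an integer. The grading prompt wording and the names parse_score and grade are hypothetical, and the demo uses a stub that always replies "10".

```python
import re
from typing import Callable

# Assumption: illustrative grading instructions, not a tuned rubric.
GRADER_TEMPLATE = """Rate how well the answer responds to the question on a scale from 1 to 10.
Reply with the number only.

Question: {question}
Answer: {answer}
"""


def parse_score(reply: str) -> int:
    """Hypothetical helper: accept only a bare integer from 1 to 10."""
    match = re.fullmatch(r"\s*(10|[1-9])\s*", reply)
    if match is None:
        raise ValueError(f"Grader reply is not a score from 1 to 10: {reply!r}")
    return int(match.group(1))


def grade(question: str, answer: str, ask: Callable[[str], str]) -> int:
    """Hypothetical helper: show the grader both the question and the answer."""
    grading_prompt = GRADER_TEMPLATE.format(question=question, answer=answer)
    return parse_score(ask(grading_prompt))


# The lambda is a stub standing in for a real model call.
score = grade("What's 2+2?", "2 + 2 = 4", ask=lambda prompt: "10")
print(score)  # 10
```

Raising an error on a malformed reply keeps a bad parse from silently skewing the results.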

In our example, the grader might assign:

  • Math question: 10 (perfect answer)
  • Oatmeal question: 4 (needs improvement)
  • Moon question: 9 (very good answer)

The average score across all questions gives you a single objective measurement: (10 + 4 + 9) ÷ 3 = 23 ÷ 3 ≈ 7.66 (truncated to two decimal places).
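
The same arithmetic in code, as a minimal sketch using the example scores. The short labels are hypothetical keys, and keeping them makes it easy to see which question pulls the average down.

```python
from statistics import mean

# Example scores from the grader; the keys are illustrative labels.
scores = {"math": 10, "oatmeal": 4, "moon": 9}

average = mean(scores.values())
weakest = min(scores, key=scores.get)  # label with the lowest score

print(f"{average:.2f}")  # 7.67
print(weakest)  # oatmeal
```

Python's formatting rounds rather than truncates, so 23 ÷ 3 prints as 7.67 here instead of 7.66.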

Step 5: Change Prompt and Repeat

Now that you have a baseline score, you can modify your prompt and run the entire process again to see if your changes improve performance.

[Figure: The five-step eval workflow with the last step, "Change Prompt and Repeat", highlighted and the revised prompt shown below.]

For example, you might add more guidance to your prompt:

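```python
# Sample input; only the final instruction differs from the baseline prompt
question = "What's 2+2?"

prompt = f"""
Please answer the user's question:

{question}

Answer the question with ample detail
"""
```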

After running the revised prompt through the same dataset and grader, you might get a higher average score of 8.7, which suggests that the additional instruction helped Claude provide better responses.
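
Repeating the process is simpler when Steps 3 and 4 are wrapped in one function, so the template is the only thing that changes between runs. In this sketch, evaluate, fake_ask, and fake_grade are hypothetical names, and the two stubs stand in for the real model and grader.

```python
from statistics import mean
from typing import Callable

BASE = "\nPlease answer the user's question:\n\n{question}\n"
TEMPLATES = {
    "v1": BASE,
    "v2": BASE + "\nAnswer the question with ample detail\n",
}

# The three example questions mapped to their example scores.
EXAMPLE_SCORES = {
    "What's 2+2?": 10,
    "How do I make oatmeal?": 4,
    "How far away is the Moon?": 9,
}


def evaluate(
    template: str,
    questions: list[str],
    ask: Callable[[str], str],
    grade: Callable[[str, str], int],
) -> float:
    """Hypothetical helper: return the average score for one template."""
    scores = []
    for question in questions:
        answer = ask(template.format(question=question))  # Step 3
        scores.append(grade(question, answer))  # Step 4
    return mean(scores)


def fake_ask(prompt: str) -> str:
    """Stub standing in for Claude: always returns the same text."""
    return "stub answer"


def fake_grade(question: str, answer: str) -> int:
    """Stub grader: ignores the answer and replays the example score."""
    return EXAMPLE_SCORES[question]


# Same questions, model, and grader for every version.
averages = {
    name: evaluate(template, list(EXAMPLE_SCORES), fake_ask, fake_grade)
    for name, template in TEMPLATES.items()
}
print(averages)
```

Because the stubs ignore the prompt text, both versions get the same average here. A difference appears only once real model and grader calls are plugged in.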

Prompt Scoring

The key benefit of this workflow is getting objective measurements of prompt performance. You can:

  • Compare different prompt versions numerically
  • Use the version with the best score
  • Continue iterating to find even better approaches

[Figure: Prompt v1 scored 7.66, and prompt v2, which adds "Answer the question with ample detail", scored 8.7.]
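
Once each version has a score, choosing between them is a simple comparison. A minimal sketch, assuming the two example scores and treating v1 as the baseline:

```python
# Average score per prompt version, taken from the example.
version_scores = {"v1": 7.66, "v2": 8.7}
baseline = "v1"  # assumption: the first draft is the baseline

# Pick the version with the highest average and measure its gain.
best = max(version_scores, key=version_scores.get)
gain = version_scores[best] - version_scores[baseline]

print(f"{best} ({gain:+.2f})")  # v2 (+1.04)
```

With only three questions, a one-point change on a single answer moves the average by about 0.33, so small gaps between versions mean more on larger datasets.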

This systematic approach replaces guesswork with measurement and gives you evidence that a change is an actual improvement rather than just a different variation.