Resources in MCP let your server expose data that your application can place directly in a prompt, so the model does not need a tool call to reach it. This is a more efficient way to give context to AI models like Claude.

Understanding Resource Requests

Once you've defined resources on your MCP server, your client needs a way to request and use them. The client acts as a bridge between your application and the MCP server: it sends the request, receives the response, and parses the data so the rest of your application doesn't have to.

For example, the MCP client sends a ReadResourceRequest for docs://documents, and the MCP server returns a ReadResourceResult containing the document names.
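
MCP messages travel as JSON-RPC 2.0, and reading a resource uses the resources/read method. Here is a minimal sketch of what that exchange might look like, written as Python dictionaries. The id value, the application/json MIME type for this resource, and the notes.md document name are assumptions for illustration.

```python
import json

# What the client sends. The id (assumed value) pairs a request with its response.
request = {
    "jsonrpc": "2.0",
    "id": 1,
    "method": "resources/read",
    "params": {"uri": "docs://documents"},
}

# What the server might send back. "notes.md" and the MIME type are assumptions.
response = {
    "jsonrpc": "2.0",
    "id": 1,
    "result": {
        "contents": [
            {
                "uri": "docs://documents",
                "mimeType": "application/json",
                # The list arrives as a JSON-encoded string, not as a nested array.
                "text": json.dumps(["report.pdf", "notes.md"]),
            }
        ]
    },
}

# Decode the string to get the document names back as a Python list.
doc_names = json.loads(response["result"]["contents"][0]["text"])
print(doc_names)  # ['report.pdf', 'notes.md']
```

You normally won't build these messages by hand, since the client session does that for you, but the shape shows why the result has to be unpacked and parsed.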

The flow is straightforward: when a user wants to reference a document (like typing "@report.pdf"), your application uses the MCP client to fetch that resource from the server and include its contents directly in the prompt sent to Claude.
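
The first step of that flow is turning "@" mentions into resource URIs. One possible sketch follows, assuming each document lives at docs://documents/ followed by its name. The mentioned_uris helper and the regular expression are hypothetical.

```python
import re

# Hypothetical pattern: an "@" not preceded by a word character (skips email
# addresses), then a dotted name (a trailing period is not captured).
MENTION = re.compile(r"(?<!\w)@([\w-]+(?:\.[\w-]+)*)")


def mentioned_uris(query: str) -> list[str]:
    """Hypothetical helper: return one resource URI per distinct @mention."""
    # dict.fromkeys drops duplicates while keeping first-seen order.
    names = dict.fromkeys(MENTION.findall(query))
    # Assumption: documents are addressed as docs://documents/<name>.
    return [f"docs://documents/{name}" for name in names]


print(mentioned_uris("What's in the @report.pdf document?"))
# ['docs://documents/report.pdf']
```

Removing duplicates up front means a document mentioned twice is fetched only once.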

Implementing Resource Reading

To read resources, add a read_resource function to your MCP client. It takes a URI identifying which resource to fetch:

python
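async def read_resource(self, uri: str) -> Any:
    # Wrap the string in AnyUrl and ask the server for that resource
    result = await self.session().read_resource(AnyUrl(uri))
    # Take the first entry; it still has to be parsed and returned
    resource = result.contents[0]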

The response from the MCP server contains a contents list. You typically only need the first element, which contains the actual resource data along with metadata like the MIME type.
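
Indexing contents[0] raises an unhelpful IndexError if the list comes back empty. A minimal sketch of a more defensive version is below. FakeSession, TextContents, ReadResult, and first_content are hypothetical stand-ins so the example runs without a server; they are not the SDK's classes.

```python
import asyncio
from dataclasses import dataclass


@dataclass
class TextContents:
    """Hypothetical stand-in for one entry of the contents list."""
    uri: str
    mimeType: str
    text: str


@dataclass
class ReadResult:
    """Hypothetical stand-in for ReadResourceResult."""
    contents: list[TextContents]


class FakeSession:
    """Hypothetical in-memory session; unknown URIs yield an empty list."""

    def __init__(self, store: dict[str, str]) -> None:
        self.store = store

    async def read_resource(self, uri: str) -> ReadResult:
        if uri not in self.store:
            return ReadResult(contents=[])
        return ReadResult(contents=[TextContents(uri, "text/plain", self.store[uri])])


async def first_content(session: FakeSession, uri: str) -> TextContents:
    """Fetch a resource and return its first entry, naming the URI on failure."""
    result = await session.read_resource(uri)
    if not result.contents:
        raise LookupError(f"No contents returned for {uri}")
    return result.contents[0]


session = FakeSession(
    {"docs://documents/report.pdf": "The report details the state of a 20m condenser tower"}
)
resource = asyncio.run(first_content(session, "docs://documents/report.pdf"))
print(resource.mimeType)  # text/plain
```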

Handling Different Content Types

Resources can return different types of content, so your client needs to parse them appropriately. The MIME type tells you how to handle the data:

python
if isinstance(resource, types.TextResourceContents):
    if resource.mimeType == "application/json":
        return json.loads(resource.text)
    
    return resource.text

This approach ensures that JSON resources are properly parsed into Python objects, while plain text resources are returned as strings. The MIME type acts as your hint for determining the correct parsing strategy.
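
The snippet above only parses text resources. MCP also allows binary contents, which arrive as a base64-encoded blob field. A minimal sketch of a parser that covers all three cases follows; TextContents, BlobContents, and parse_contents are hypothetical stand-ins rather than the SDK's own names.

```python
import base64
import json
from dataclasses import dataclass
from typing import Any, Optional, Union


@dataclass
class TextContents:
    """Hypothetical stand-in for text resource contents."""
    text: str
    mimeType: Optional[str] = None


@dataclass
class BlobContents:
    """Hypothetical stand-in for binary contents; blob is a base64 string."""
    blob: str
    mimeType: Optional[str] = None


def parse_contents(resource: Union[TextContents, BlobContents]) -> Any:
    """Hypothetical helper: pick a parsing strategy from the type and MIME type."""
    if isinstance(resource, TextContents):
        if resource.mimeType == "application/json":
            return json.loads(resource.text)
        # Plain text, other text types, or a missing MIME type: keep the string.
        return resource.text
    # Binary data: undo the base64 encoding to recover the raw bytes.
    return base64.b64decode(resource.blob)


print(parse_contents(TextContents('["report.pdf"]', "application/json")))  # ['report.pdf']
print(parse_contents(TextContents("hello", "text/plain")))  # hello

encoded = base64.b64encode(b"raw bytes").decode("ascii")
print(parse_contents(BlobContents(encoded, "application/octet-stream")))  # b'raw bytes'
```

Checking the content class before the MIME type matters: the class tells you which field holds the data, and the MIME type only tells you how to interpret it.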

Required Imports

To make this work properly, you'll need these imports in your MCP client:

python
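import json
from typing import Any
from mcp import types
from pydantic import AnyUrl

The json module parses JSON responses, and AnyUrl validates the URI string and converts it to the type the session expects. Any is the return annotation on read_resource, and types provides TextResourceContents for the isinstance check.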

Testing Resource Access

Once read_resource is implemented, you can test it through your CLI application. When you type something like "What's in the @report.pdf document?", the system should:

  • Show available resources in an autocomplete list
  • Allow you to select a resource
  • Fetch the resource content automatically
  • Include that content in the prompt to Claude
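
The autocomplete step can be sketched as a prefix filter over the names returned by docs://documents. The complete_mention helper, the case-insensitive matching, and the notes.md name are assumptions; a real CLI would hook this logic into its own input library.

```python
def complete_mention(line: str, doc_names: list[str]) -> list[str]:
    """Hypothetical helper: suggest names for the @mention being typed."""
    # Only the word at the end of the line is still being typed.
    last_word = line.split(" ")[-1]
    if not last_word.startswith("@"):
        return []
    # Assumption: matching ignores case.
    prefix = last_word[1:].lower()
    return sorted(name for name in doc_names if name.lower().startswith(prefix))


names = ["report.pdf", "notes.md"]  # "notes.md" is a hypothetical document
print(complete_mention("What's in the @re", names))  # ['report.pdf']
print(complete_mention("What's in the @", names))  # ['notes.md', 'report.pdf']
```

Fetching the name list once and filtering it locally avoids a server request on every keystroke.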

Figure: MCP Inspector reading docs://documents/report.pdf, whose text is "The report details the state of a 20m condenser tower".

The key advantage is that Claude receives the document content directly in the prompt. It can answer on the first request instead of asking for a tool call and waiting for the result, which saves a round trip and makes interactions faster.
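
To show what "directly in the prompt" can mean in practice, here is a minimal sketch that combines fetched documents and the user's question into one user message. The build_message helper and the prompt wording are assumptions; any layout that clearly separates the documents from the question should work.

```python
def build_message(query: str, docs: dict[str, str]) -> dict[str, str]:
    """Hypothetical helper: inline already-fetched documents ahead of the question."""
    # Assumed layout: label each document with its name so the @mention is traceable.
    sections = [f"Contents of {name}:\n{text}" for name, text in docs.items()]
    sections.append(f"Question: {query}")
    return {"role": "user", "content": "\n\n".join(sections)}


message = build_message(
    "What's in the @report.pdf document?",
    {"report.pdf": "The report details the state of a 20m condenser tower"},
)
print(message["content"])
# Contents of report.pdf:
# The report details the state of a 20m condenser tower
#
# Question: What's in the @report.pdf document?
```

The trade-off is prompt size: every inlined document uses context space whether or not Claude needs all of it.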

Integration with Your Application

Other parts of your application call the MCP client code you write. The read_resource function becomes a building block they can use to fetch a document's contents, list the available documents by reading docs://documents, or add resource data to prompts.

This separation of concerns keeps your code clean: the MCP client handles communication with the server, while your application logic focuses on how to use that data effectively.
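
One way to express that split is to have application code depend only on a read_resource interface. In this sketch, ResourceReader, DocumentService, and FakeClient are hypothetical names, and the URIs follow the docs://documents pattern used in this lesson.

```python
import asyncio
from typing import Any, Protocol


class ResourceReader(Protocol):
    """Hypothetical interface: anything with an async read_resource method."""

    async def read_resource(self, uri: str) -> Any: ...


class DocumentService:
    """Hypothetical application layer: knows the URIs, not the protocol."""

    def __init__(self, client: ResourceReader) -> None:
        self.client = client

    async def list_documents(self) -> list[str]:
        return await self.client.read_resource("docs://documents")

    async def get_document(self, name: str) -> str:
        return await self.client.read_resource(f"docs://documents/{name}")


class FakeClient:
    """Hypothetical test double that returns already-parsed values."""

    data = {
        "docs://documents": ["report.pdf"],
        "docs://documents/report.pdf": "The report details the state of a 20m condenser tower",
    }

    async def read_resource(self, uri: str) -> Any:
        return self.data[uri]


async def load_all(service: DocumentService) -> dict[str, str]:
    """List the documents, then fetch each one by name."""
    names = await service.list_documents()
    return {name: await service.get_document(name) for name in names}


docs = asyncio.run(load_all(DocumentService(FakeClient())))
print(list(docs))  # ['report.pdf']
```

Because DocumentService only needs read_resource, you can pass it the real MCP client in the CLI and a fake one in tests without changing its code.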