When building applications with Claude, understanding the complete request lifecycle helps you make better architectural decisions and debug issues more effectively. Let's walk through what happens from the moment a user clicks "send" in your chat interface to when Claude's response appears on screen.

Chat window with a message from "You" reading "What is quantum computing?", a blank input box and a Send button.

The Five-Step Request Flow

Every interaction with Claude follows a predictable pattern with five distinct phases: request to server, request to Anthropic API, model processing, response to server, and response to client.

Step 1, Request to Server: a web or mobile app sends "What is quantum computing?" as a request to your server.

Why You Need a Server

You should never make requests to the Anthropic API directly from client-side code. Here's why:

  • API requests require a secret API key for authentication
  • Exposing this key in client code creates a serious security vulnerability
  • Anyone could extract the key and make unauthorized requests

Instead, your web or mobile app sends requests to your own server, which then communicates with the Anthropic API using the securely stored key.
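
Here's a minimal sketch of that split, assuming the key lives in an environment variable on your server. The names handle_chat and fake_anthropic, the "text" and "reply" fields, and the ANTHROPIC_API_KEY variable are assumptions for illustration, and the upstream call is faked so the example runs offline.

```python
import os


def handle_chat(client_body, call_anthropic):
    """Hypothetical server-side handler: the client sends text, never a key."""
    # Assumption: the secret is stored in this server environment variable.
    api_key = os.environ["ANTHROPIC_API_KEY"]
    user_text = client_body["text"]  # hypothetical field in the client payload
    reply = call_anthropic(api_key, user_text)
    # Only the reply is returned, so the key stays on the server.
    return {"reply": reply}


def fake_anthropic(api_key, user_text):
    """Hypothetical stand-in for the real API call; it just echoes the input."""
    return f"You asked: {user_text}"


# Placeholder value so the sketch runs even when no real key is configured.
os.environ.setdefault("ANTHROPIC_API_KEY", "placeholder-key")
response = handle_chat({"text": "What is quantum computing?"}, fake_anthropic)
print(response)  # {'reply': 'You asked: What is quantum computing?'}
```

In a real app, handle_chat would sit behind an HTTP route in whichever web framework you use.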

Making API Requests

When your server contacts the Anthropic API, you can either use an official SDK or make plain HTTP requests. Anthropic provides SDKs for several languages, including Python, TypeScript/JavaScript, Go, and Ruby.

Request to Anthropic API step: input text is placed inside a "user" message, which is then placed in a list of messages.

Every request must include these four pieces of information:

  • API Key - Authenticates your request with Anthropic (sent as a header, not in the request body)
  • Model - Name of the model to use (like "claude-haiku-4-5")
  • Messages - List containing the user's input text
  • Max Tokens - Limit for how many tokens Claude can generate
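
As a rough sketch, here's how those four items could map onto a plain HTTP request using only the standard library. The endpoint URL, the header names, and the version string are not part of this lesson; they come from the API reference. The build_request helper and the 1024-token limit are illustrative. The request is built but not sent.

```python
import json
import urllib.request


def build_request(api_key, user_text):
    """Hypothetical helper that assembles (but does not send) a request."""
    body = {
        "model": "claude-haiku-4-5",  # Model
        "max_tokens": 1024,  # Max Tokens (illustrative limit)
        # Messages: the input text goes inside a "user" message in a list.
        "messages": [{"role": "user", "content": user_text}],
    }
    return urllib.request.Request(
        "https://api.anthropic.com/v1/messages",  # Messages API endpoint
        data=json.dumps(body).encode("utf-8"),
        headers={
            "x-api-key": api_key,  # API Key
            "anthropic-version": "2026-10-21",  # API version
            "content-type": "application/json",
        },
        method="POST",
    )


request = build_request("placeholder-key", "What is quantum computing?")
print(request.get_method(), request.full_url)
```

With a real key, passing the result to urllib.request.urlopen would send it. An SDK handles the URL and headers for you.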

Inside Claude's Processing

Once Anthropic receives your request, Claude processes it through four main stages: tokenization, embedding, contextualization, and generation.

Tokenization: the user input "What is quantum computing?" split into tokens "What", "is", "quantum", "computing" and "?".

Tokenization

Claude first breaks your input text into smaller chunks called tokens. These can be whole words, parts of words, spaces, or symbols. For simplicity, think of each word as one token.
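
The one-word-per-token simplification can be sketched with a regular expression. This is a toy splitter, not Claude's tokenizer: toy_tokenize is a hypothetical name, and a real tokenizer may split the same text differently.

```python
import re


def toy_tokenize(text):
    """Hypothetical splitter: one token per word or punctuation mark."""
    # \w+ matches a run of word characters; [^\w\s] matches a single symbol.
    return re.findall(r"\w+|[^\w\s]", text)


tokens = toy_tokenize("What is quantum computing?")
print(tokens)  # ['What', 'is', 'quantum', 'computing', '?']
```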

Embedding

Each token is converted into an embedding - a long list of numbers that represents the token's range of possible meanings before any context is considered. Think of embeddings as numerical definitions: tokens with related meanings end up with similar numbers.

Diagram branching "quantum" to the four meanings listed below, plus its Latin root "quantus", meaning how much.

Words often have multiple meanings. For example, "quantum" could refer to:

  • A discrete unit of physical quantity (physics)
  • Quantum mechanics or quantum physics concepts
  • Something extremely small or subatomic
  • Quantum computing applications
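
To get a feel for the idea, here's a small sketch that treats embedding as a table lookup and compares vectors with cosine similarity, one common way to measure how related two vectors are. The three-number vectors are made up for illustration, and real embeddings are far longer and learned during training.

```python
import math

# Assumption: made-up three-number vectors, not real model values.
EMBEDDINGS = {
    "quantum": [0.9, 0.7, 0.1],
    "physics": [0.8, 0.6, 0.2],
    "banana": [0.1, 0.0, 0.9],
}


def cosine(a, b):
    """Cosine similarity: closer to 1 means the vectors point the same way."""
    dot = sum(x * y for x, y in zip(a, b))
    return dot / (math.hypot(*a) * math.hypot(*b))


related = cosine(EMBEDDINGS["quantum"], EMBEDDINGS["physics"])
unrelated = cosine(EMBEDDINGS["quantum"], EMBEDDINGS["banana"])
print(related > unrelated)  # True
```

Notice that the lookup returns the same vector for "quantum" no matter which meaning the user intends. Telling those meanings apart requires context.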

Contextualization

Claude refines each embedding based on the surrounding tokens to determine the most likely meaning in context. The numbers shift toward the meaning that fits: next to "computing", the embedding for "quantum" leans toward quantum computing rather than a physical unit.

The Contextualization stage of the Anthropic API joined to five columns of decimals, such as -0.34 and 0.87, linked by arcs.
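
This lesson doesn't say how the refinement works, so the sketch below borrows a stripped-down form of dot-product attention as a stand-in: each vector becomes a weighted average of the vectors in its sentence. The two-number vectors and the contextualize helper are hypothetical, and this is not Claude's actual architecture.

```python
import math

# Assumption: made-up vectors where index 0 is "physics-like"
# and index 1 is "computing-like".
VECTORS = {
    "quantum": [1.0, 1.0],
    "mechanics": [2.0, 0.0],
    "computing": [0.0, 2.0],
}


def contextualize(tokens):
    """Hypothetical simplified attention with no learned weights."""
    vectors = [VECTORS[t] for t in tokens]
    scale = math.sqrt(len(vectors[0]))
    refined = []
    for query in vectors:
        # Score this token against every token in the sentence.
        scores = [sum(q * k for q, k in zip(query, key)) / scale for key in vectors]
        # Softmax turns the scores into weights that sum to 1.
        exps = [math.exp(s - max(scores)) for s in scores]
        weights = [e / sum(exps) for e in exps]
        # The refined vector is the weighted average of all vectors.
        refined.append(
            [sum(w * v[i] for w, v in zip(weights, vectors)) for i in range(len(query))]
        )
    return refined


print(contextualize(["quantum", "mechanics"])[0])  # [1.5, 0.5]
print(contextualize(["quantum", "computing"])[0])  # [0.5, 1.5]
```

The same starting vector for "quantum" ends up in two different places depending on its neighbor. This toy lets every token see every other token, while many text-generating models only let a token look at earlier ones.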

Generation

The contextualized embeddings pass through an output layer that calculates a probability for each possible next token. Claude doesn't always pick the highest-probability token - it samples with controlled randomness, so likely tokens are chosen more often while responses stay natural and varied.

Next-word probabilities from the output layer: 30% "Quantum", 23% "Great", 19% "Are", 10% "What", 10% "This", 8% "To".
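
Using those same percentages, here's a minimal sketch of the difference between always taking the top choice and sampling in proportion to probability. Plain weighted sampling is an assumption made for illustration and may not match the exact sampling method Claude uses.

```python
import random

# Probabilities from the output layer example above.
probabilities = {
    "Quantum": 0.30,
    "Great": 0.23,
    "Are": 0.19,
    "What": 0.10,
    "This": 0.10,
    "To": 0.08,
}

# Always taking the top choice gives the same word every time.
greedy = max(probabilities, key=probabilities.get)
print(greedy)  # Quantum

# Assumption: plain weighted sampling stands in for "controlled randomness".
rng = random.Random(0)  # fixed seed so the run is repeatable
samples = rng.choices(
    list(probabilities), weights=list(probabilities.values()), k=1000
)
print(samples[:5])
```

Over many draws, "Quantum" should show up roughly 30% of the time, which is why the same prompt can produce different openings.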

After selecting a token, Claude appends it to the sequence and repeats the process, so each new token depends on both your input and everything generated so far.
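
That loop can be sketched as follows. The NEXT table and pick_next function are hypothetical stand-ins for the model: they look only at the last token, whereas a real model considers the whole sequence.

```python
# Assumption: a fixed lookup table stands in for the model's prediction.
NEXT = {"?": "Quantum", "Quantum": "mechanics", "mechanics": "is", "is": "a"}


def pick_next(sequence):
    """Hypothetical stand-in that chooses a token from the last one seen."""
    return NEXT[sequence[-1]]


prompt = ["What", "is", "quantum", "computing", "?"]
sequence = list(prompt)
for _ in range(4):
    # Each chosen token becomes part of the input for the next step.
    sequence.append(pick_next(sequence))

generated = sequence[len(prompt):]
print(generated)  # ['Quantum', 'mechanics', 'is', 'a']
```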

When Claude Stops Generating

After each token, three conditions are checked, and generation stops as soon as one of them is met:

Output tokens "Quantum mechanics is a form of computing." end in an end-of-sequence token, with the three stop checks below.

  • Max tokens reached - Has it hit the limit you specified?
  • Natural ending - Did it generate an end-of-sequence token?
  • Stop sequence - Did it encounter a predefined stop phrase?
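
These three checks might look something like the sketch below, run against the example output. The function names, the "<eos>" marker, and the order of the checks are assumptions. The reason labels (end_turn, stop_sequence, max_tokens) follow the API's stop reason values as best understood, so confirm them in the API reference.

```python
EOS = "<eos>"  # hypothetical end-of-sequence marker


def check_stop(tokens, max_tokens, stop_sequences):
    """Hypothetical check: return why to stop, or None to keep going."""
    if tokens[-1] == EOS:
        return "end_turn"  # natural ending
    text = " ".join(tokens)
    if any(text.endswith(stop) for stop in stop_sequences):
        return "stop_sequence"  # predefined stop phrase
    if len(tokens) >= max_tokens:
        return "max_tokens"  # hit the limit from the request
    return None


def run(stream, max_tokens, stop_sequences=()):
    """Consume a scripted token stream until one of the checks fires."""
    output = []
    for token in stream:
        output.append(token)
        reason = check_stop(output, max_tokens, stop_sequences)
        if reason:
            return reason
    return None


stream = ["Quantum", "mechanics", "is", "a", "form", "of", "computing", ".", EOS]
print(run(stream, 100))  # end_turn
print(run(stream, 3))  # max_tokens
print(run(stream, 100, ["form of"]))  # stop_sequence
```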

The API Response

When generation completes, the API sends back a structured response containing:

  • Message - The generated text
  • Usage - Count of input and output tokens
  • Stop Reason - Why generation ended

Response flowing from the Anthropic API back to the Anthropic SDK on your server, with output text in an "assistant" message.

Your server receives this response and forwards the generated text back to your client application, where it appears in the user interface.
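
Here's a sketch of how a server might unpack that response before forwarding it. The JSON field names are assumptions based on the Messages API and should be checked against its reference. The sample text and token counts are made up, and to_client_payload with its "reply" and "truncated" fields is a hypothetical helper.

```python
import json

# Assumption: a hand-written sample in the assumed response shape.
raw = """
{
  "role": "assistant",
  "content": [{"type": "text", "text": "Quantum computing is"}],
  "stop_reason": "max_tokens",
  "usage": {"input_tokens": 12, "output_tokens": 3}
}
"""


def to_client_payload(response):
    """Hypothetical helper that keeps only what the client needs."""
    # Message: join the text blocks from the content list.
    text = "".join(b["text"] for b in response["content"] if b["type"] == "text")
    # Stop Reason: hitting the token limit means the reply was cut short.
    truncated = response["stop_reason"] == "max_tokens"
    return {"reply": text, "truncated": truncated}


response = json.loads(raw)
usage = response["usage"]  # Usage: handy for server-side logging
total_tokens = usage["input_tokens"] + usage["output_tokens"]
payload = to_client_payload(response)
print(total_tokens)  # 15
print(payload)  # {'reply': 'Quantum computing is', 'truncated': True}
```

Passing along a flag like "truncated" lets the interface tell the user that an answer ended early instead of showing it as complete.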

A chat app's question "What is quantum computing?" goes to your server's Anthropic SDK, then the Anthropic API, and back.

Key Takeaways

Understanding this flow helps you:

  • Design secure architectures that protect your API keys
  • Set appropriate token limits for your use case
  • Handle different stop reasons in your application logic
  • Debug issues by pinpointing the step in the pipeline where they occur

Don't worry about memorizing every detail - the goal is to get familiar with the terminology and the overall process you'll encounter when working with Claude's API.