Agents are a shift away from the structured workflows we've been working with. Workflows fit best when you know the exact steps needed to complete a task; agents fit best when you can't list those steps in advance. Instead of defining a rigid sequence, you give Claude a goal and a set of tools, then let it decide how to combine those tools to reach the goal.

[Figure: A goal and a set of tools feed into Claude, which plans how to use them. Reliable, economical task completion is often harder with agents.]

This flexibility makes agents attractive for applications that must handle varied, unpredictable tasks. You can build an agent once, confirm it works reasonably well, and then deploy it against a wide range of problems. The trade-off is in reliability and cost, which we'll explore later.
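The "goal plus tools" idea can be sketched as a loop: the model looks at what has happened so far, then either calls a tool or gives a final answer. This is a minimal sketch, not a real client. The names Step, run_agent, fake_model, and the add tool are hypothetical, and fake_model is a scripted stand-in for a call to Claude.

```python
from dataclasses import dataclass, field
from typing import Callable, Optional


@dataclass
class Step:
    """Hypothetical model decision: call a tool, or give a final answer."""
    tool: Optional[str] = None
    args: dict = field(default_factory=dict)
    answer: Optional[str] = None


def run_agent(goal: str, tools: dict, choose_step: Callable, max_steps: int = 10):
    """Hypothetical agent loop: the model, not this code, picks each next step."""
    history = [("goal", goal)]
    for _ in range(max_steps):
        step = choose_step(history)
        if step.tool is None:
            return step.answer  # no tool requested, so the model is done
        result = tools[step.tool](**step.args)
        history.append((step.tool, result))  # feed the result back to the model
    raise RuntimeError("step budget exhausted")


def fake_model(history: list) -> Step:
    """Assumption: a scripted stand-in for Claude, so the sketch runs offline."""
    name, value = history[-1]
    if name == "goal":
        return Step(tool="add", args={"a": 2, "b": 3})
    return Step(answer=f"The sum is {value}")


answer = run_agent("What is 2 + 3?", {"add": lambda a, b: a + b}, fake_model)
print(answer)  # The sum is 5
```

The loop contains no task-specific steps. Because the model decides how many tool calls to make, a cap such as max_steps is one simple way to bound cost.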

How Tools Make the Agent

The real power of agents lies in their ability to combine simple tools in unexpected ways. Consider a basic set of datetime tools:

[Figure: Table of the three datetime tools listed below, illustrating that we rely on Claude to combine different tools.]

  • get_current_datetime - Gets the current date and time
  • add_duration_to_datetime - Adds time to a given date
  • set_reminder - Creates a reminder for a specific time
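To show how small each tool can be, here is one possible implementation. Only the three function names come from the list above; the parameters, the timestamp format, and the in-memory REMINDERS list are assumptions. The final dictionary shows how one tool could be described to Claude with a name, a description, and a JSON Schema for its inputs.

```python
from datetime import datetime, timedelta

FMT = "%Y-%m-%d %H:%M"  # assumption: tools exchange timestamps as strings
REMINDERS = []          # assumption: in-memory store instead of a real scheduler


def get_current_datetime() -> str:
    """Return the current local date and time."""
    return datetime.now().strftime(FMT)


def add_duration_to_datetime(datetime_str: str, days: int = 0, hours: int = 0) -> str:
    """Return datetime_str shifted by the given days and hours (assumed parameters)."""
    start = datetime.strptime(datetime_str, FMT)
    return (start + timedelta(days=days, hours=hours)).strftime(FMT)


def set_reminder(content: str, timestamp: str) -> str:
    """Record a reminder and return a confirmation message."""
    REMINDERS.append((timestamp, content))
    return f"Reminder set for {timestamp}: {content}"


# Description of one tool for the model; the properties match the assumed signature.
add_duration_schema = {
    "name": "add_duration_to_datetime",
    "description": "Adds days and hours to a 'YYYY-MM-DD HH:MM' timestamp.",
    "input_schema": {
        "type": "object",
        "properties": {
            "datetime_str": {"type": "string"},
            "days": {"type": "integer"},
            "hours": {"type": "integer"},
        },
        "required": ["datetime_str"],
    },
}

print(add_duration_to_datetime("2025-01-30 09:00", days=3))  # 2025-02-02 09:00
```

Using one timestamp format throughout means the output of one tool can be passed directly as the input of the next.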

These tools seem simple individually, but Claude can chain them together to handle surprisingly complex requests:

[Figure: Six tasks mapped to tool chains, such as a dated reminder mapped to set_reminder and a 1000th birthday mapped to add_duration_to_datetime.]

For "What's the time?", Claude simply calls get_current_datetime. For "What day of the week is it in 11 days?", it calls get_current_datetime and passes the result to add_duration_to_datetime. To set a gym reminder for next Wednesday, it might use all three tools in sequence: get today's date, add the days until Wednesday, then set the reminder for the resulting date.
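Written out by hand, those three chains might look like the sketch below. In a real agent Claude chooses the calls; here they are hard-coded so the data flow is visible. The tool signatures are assumptions, the clock is frozen at an arbitrary Monday so results are repeatable, and "next Wednesday" is read as the first Wednesday after today.

```python
from datetime import datetime, timedelta


def get_current_datetime() -> datetime:
    return datetime(2025, 1, 6, 9, 0)  # assumption: frozen clock, a Monday


def add_duration_to_datetime(start: datetime, days: int) -> datetime:
    return start + timedelta(days=days)  # assumed signature


def set_reminder(content: str, when: datetime) -> str:
    return f"{content} on {when:%Y-%m-%d}"  # assumed stub: no real scheduling


# "What's the time?": one tool.
time_now = f"{get_current_datetime():%H:%M}"

# "What day of the week is it in 11 days?": two tools.
weekday = add_duration_to_datetime(get_current_datetime(), days=11).strftime("%A")

# "Remind me to go to the gym next Wednesday": three tools.
today = get_current_datetime()
WEDNESDAY = 2  # datetime.weekday() counts Monday as 0
days_ahead = (WEDNESDAY - today.weekday()) % 7 or 7  # if today is Wednesday, skip a week
reminder = set_reminder("Gym", add_duration_to_datetime(today, days_ahead))

print(time_now)  # 09:00
print(weekday)   # Friday
print(reminder)  # Gym on 2025-01-08
```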

Claude can also recognize when it needs more information. If you ask "When does my 90-day warranty expire?", none of the tools can supply the purchase date, so Claude can ask you for it before calculating the expiration date.
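A rough way to picture that decision, assuming a hypothetical next_action function standing in for Claude's reasoning: if the input the tool needs is missing, reply with a question; otherwise, call the tool. The tool signature, the purchase_date key, and the sample date are all assumptions.

```python
from datetime import date, timedelta


def add_duration_to_datetime(start: date, days: int) -> date:
    return start + timedelta(days=days)  # assumed signature


def next_action(known_facts: dict, warranty_days: int = 90) -> tuple:
    """Hypothetical stand-in for the model: ask first, compute once inputs exist."""
    if "purchase_date" not in known_facts:
        return ("ask_user", "When did you purchase the item?")
    expires = add_duration_to_datetime(known_facts["purchase_date"], warranty_days)
    return ("answer", expires.isoformat())


first = next_action({})                                    # nothing known yet
second = next_action({"purchase_date": date(2025, 3, 1)})  # after the user replies

print(first)   # ('ask_user', 'When did you purchase the item?')
print(second)  # ('answer', '2025-05-30')
```

With an agent, you don't write this branch yourself; Claude infers it from the request and the tool descriptions.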

Tools Should Be Abstract

The key to building effective agents is to provide reasonably abstract tools rather than hyper-specialized ones. Claude Code is a good example of this principle.

[Figure: Tools Claude Code has, including LS and WebFetch, compared with tools it does not have, such as Run Tests and Create Migration.]

Claude Code has access to generic, flexible tools like:

  • bash - Run any command
  • read - Read any file
  • write - Create any file
  • edit - Modify files
  • glob - Find files
  • grep - Search file contents

Notably, it has no specialized tools like "refactor code" or "install dependencies." Instead, Claude combines the basic tools to accomplish those tasks; installing dependencies, for example, is just a package-manager command run through bash. This abstraction lets it handle programming scenarios its developers never explicitly planned for.
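As an illustration, a simple "rename this function" refactor can be built from generic tools alone. The functions below are simplified, hypothetical versions named after the tools in the list; they are not Claude Code's implementations or signatures. The sample files are made up, and the rename is plain text replacement rather than syntax-aware refactoring.

```python
import re
import tempfile
from pathlib import Path


# Hypothetical, simplified versions of the generic tools.
def read(path: Path) -> str:
    return path.read_text()


def write(path: Path, text: str) -> None:
    path.write_text(text)


def glob(root: Path, pattern: str) -> list:
    return sorted(root.glob(pattern))


def grep(pattern: str, paths: list) -> list:
    """Return the files whose contents match the regex."""
    return [p for p in paths if re.search(pattern, read(p))]


def edit(path: Path, old: str, new: str) -> None:
    """Replace every occurrence of old with new (plain text match)."""
    write(path, read(path).replace(old, new))


with tempfile.TemporaryDirectory() as tmp:
    root = Path(tmp)
    # Made-up project files for the demo.
    write(root / "a.py", "def fetch():\n    return 1\n")
    write(root / "b.py", "from a import fetch\nprint(fetch())\n")
    write(root / "c.py", "x = 2\n")

    # "Rename fetch to load" expressed as glob -> grep -> edit.
    matches = grep(r"\bfetch\b", glob(root, "*.py"))
    for path in matches:
        edit(path, "fetch", "load")

    changed = [p.name for p in matches]
    contents = {p.name: read(p) for p in glob(root, "*.py")}

print(changed)  # ['a.py', 'b.py']
```

None of these functions knows anything about refactoring; the task lives entirely in the order of the calls.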

Best Practice: Combinable Tools

When designing agents, provide tools that Claude can combine in creative ways. For example, a social media video agent might include:

[Figure: The four tools for a social media video agent (bash, generate_image, text_to_speech, and post_media), listed below.]

  • bash - Run FFmpeg for video processing
  • generate_image - Create images from prompts
  • text_to_speech - Convert text to audio
  • post_media - Upload content to social platforms

This tool set supports both simple requests (create and post a video) and more interactive exchanges, where the agent might generate a sample image, get the user's approval, and only then create the video.

[Figure: Two Marketing Agent chats. In one, the user asks the agent to create and post a Python video; in the other, the agent offers an image and asks whether it works.]
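The sketch below shows how the same four tools could cover both kinds of conversation. Every tool is a hypothetical stub that only logs its call, and the file names, the make_video helper, and the ask_user callback are assumptions. The call order is hard-coded here for clarity; in an agent, Claude would choose it.

```python
calls = []  # log of tool calls, so each run's path is visible


# Hypothetical stubs: they record the call and return a made-up value.
def generate_image(prompt: str) -> str:
    calls.append("generate_image")
    return "image.png"


def text_to_speech(text: str) -> str:
    calls.append("text_to_speech")
    return "audio.mp3"


def bash(command: str) -> None:
    calls.append("bash")  # a real tool would execute the command


def post_media(path: str) -> str:
    calls.append("post_media")
    return f"posted {path}"


def make_video(topic: str, ask_user=None, max_drafts: int = 3) -> str:
    """Hypothetical helper: one order of calls Claude might pick."""
    calls.clear()
    prompt = topic
    for _ in range(max_drafts):
        image = generate_image(prompt)
        feedback = ask_user(image) if ask_user else "yes"
        if feedback == "yes":
            break
        prompt = f"{topic}; {feedback}"  # fold the feedback into the next draft
    else:
        return "not posted"  # no draft was approved
    audio = text_to_speech(topic)
    # Loop the still image for the length of the audio track.
    bash(f"ffmpeg -loop 1 -i {image} -i {audio} -shortest video.mp4")
    return post_media("video.mp4")


# Simple request: no approval step.
make_video("Python tips")
simple = list(calls)

# Interactive request: the user rejects the first image, then approves.
replies = iter(["make it blue", "yes"])
make_video("Python tips", ask_user=lambda image: next(replies))
interactive = list(calls)

print(simple)       # ['generate_image', 'text_to_speech', 'bash', 'post_media']
print(interactive)  # same calls, with generate_image used twice
```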

The agent can adapt its approach to user feedback and preferences, which is hard to achieve with a rigid workflow whose steps are fixed in advance. That adaptability is what makes agents well suited to dynamic, user-responsive applications.