Workflows and agents are strategies for handling user tasks that Claude can't complete in a single request. You've been building both throughout this course. For example, when you gave Claude tools and let it figure out how to complete a task, that was an agent.

When to Use Workflows vs Agents

[Figure: Side-by-side definitions of workflows and agents, and when to use each.]

The decision comes down to how well you understand the task:

  • Use workflows when you can picture the exact flow or steps that Claude should go through to solve a problem, or when your app's UX constrains users to a set of tasks
  • Use agents when you're not sure exactly what task or task parameters you'll give to Claude

A workflow is a series of calls to Claude that solves a specific problem through predetermined steps. An agent gives Claude a goal and a set of tools, and Claude decides how to use those tools to reach the goal.
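
The difference shows up in who controls the next step. Here is a minimal sketch, assuming a hypothetical `ask` function that stands in for one request to Claude. The summarize-then-translate task, the `"tool: argument"` reply format, and the turn limit are all illustrative; a real agent would use the API's structured tool use instead of parsing text.

```python
from typing import Callable, Dict

# Assumption: `ask` stands in for one request to Claude (prompt in, text out).
Ask = Callable[[str], str]


def run_workflow(ask: Ask, text: str) -> str:
    """Workflow: your code fixes the order and number of calls."""
    summary = ask(f"Summarize: {text}")
    return ask(f"Translate to French: {summary}")


def run_agent(
    ask: Ask,
    tools: Dict[str, Callable[[str], str]],
    goal: str,
    max_turns: int = 5,  # hypothetical safety limit
) -> str:
    """Agent: the model picks the next tool, or decides it is done."""
    history = [f"Goal: {goal}", f"Tools: {', '.join(tools)}"]
    for _ in range(max_turns):
        reply = ask("\n".join(history))
        # Hypothetical reply format: "tool_name: argument" or "done: answer".
        action, _sep, argument = reply.partition(":")
        action, argument = action.strip(), argument.strip()
        if action == "done":
            return argument
        if action in tools:
            result = tools[action](argument)
        else:
            result = "error: unknown tool"
        # Feed the tool result back so the model can choose its next step.
        history.append(f"{action}({argument}) -> {result}")
    raise RuntimeError("agent hit the turn limit")


# Scripted replies replace the model so the example runs offline.
scripted = iter(["upper: hello", "done: HELLO"])
answer = run_agent(lambda prompt: next(scripted), {"upper": str.upper}, "Shout hello")
print(answer)  # HELLO
```

The workflow always makes exactly two calls in the same order, while the number and order of the agent's steps depend on what the model replies.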

Example: Image to CAD Workflow

[Figure: The four-step image to CAD workflow, with the grading step looping back to the modeling step, then Done.]

Let's look at a practical workflow example. Imagine building a web app where users drag and drop an image of a metal part, and the app generates a STEP file (an industry-standard format for exchanging 3D CAD models) from it.

We know what needs to happen when a user supplies an image, and we can write it in code as a predefined series of steps. That makes this task a strong candidate for a workflow.

Here's how the workflow breaks down:

  1. Feed the image into Claude and ask it to describe the object
  2. Ask Claude to model the object from that description using CadQuery, a Python library for scripting 3D CAD models
  3. Render the model as an image
  4. Ask Claude to grade the rendering against the original image. If there are issues, return to step 2 to fix them
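
These four steps might be wired together roughly as follows. This is a sketch under stated assumptions: `CadSteps`, its four fields, the part dimensions, and the attempt limit are hypothetical, and offline stubs replace the Claude calls and the renderer. The CadQuery code is only produced as text here, never executed.

```python
from dataclasses import dataclass
from typing import Callable, Optional


@dataclass
class CadSteps:
    """Hypothetical container holding one callable per workflow step."""
    describe: Callable[[bytes], str]                # image -> description
    model: Callable[[str, Optional[str]], str]      # description, issues -> script
    render: Callable[[str], bytes]                  # script -> rendering
    grade: Callable[[bytes, bytes], Optional[str]]  # issues, or None if it passes


def image_to_cad(image: bytes, steps: CadSteps, max_attempts: int = 3) -> str:
    """Return the first CadQuery script whose rendering passes grading."""
    description = steps.describe(image)            # step 1 runs once
    issues: Optional[str] = None
    for _ in range(max_attempts):                  # assumed attempt limit
        script = steps.model(description, issues)  # step 2
        rendering = steps.render(script)           # step 3
        issues = steps.grade(image, rendering)     # step 4
        if issues is None:
            return script
    raise RuntimeError(f"model still has issues: {issues}")


def fake_model(description: str, issues: Optional[str]) -> str:
    """Stub for Claude: omits the hole until the grader reports an issue."""
    part = 'cq.Workplane("XY").box(40, 20, 5)'
    if issues:
        part += '.faces(">Z").workplane().hole(6)'
    return f"import cadquery as cq\nresult = {part}\n"


steps = CadSteps(
    describe=lambda image: "a flat plate with one center hole",
    model=fake_model,
    render=lambda script: script.encode(),  # stub: no real rendering
    grade=lambda original, rendering: (
        None if b".hole(" in rendering else "missing center hole"
    ),
)

script = image_to_cad(b"fake image bytes", steps)
print(script)
```

The description is computed once because the input image never changes; only modeling, rendering, and grading repeat. To produce the STEP file, you could run the accepted script in a sandbox (it is model-generated code) and call `cq.exporters.export(result, "part.step")`.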

The Evaluator-Optimizer Pattern

[Figure: Evaluator-optimizer loop. Input goes to the Producer, its Submission goes to the Grader, then either Feedback returns to the Producer or the Accepted result goes to Output.]

This modeling workflow is an example of the evaluator-optimizer pattern. Here's how it works:

  • Producer: Takes input and creates output (Claude using CadQuery to model the part and create a rendering)
  • Grader: Evaluates the output against a set of criteria (Claude comparing the rendering to the original image)
  • Feedback loop: If the grader doesn't accept the output, feedback goes back to the producer for improvement
  • Iteration: The cycle repeats until the grader accepts the output
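
Stripped of CAD details, the pattern can be written as one reusable loop. This is a minimal sketch: `Verdict`, the function names, and the title-shortening task are hypothetical, and `max_rounds` is an added assumption so the cycle ends even if the grader never accepts.

```python
from dataclasses import dataclass
from typing import Callable, List, Tuple, TypeVar

Task = TypeVar("Task")
Output = TypeVar("Output")


@dataclass
class Verdict:
    """Hypothetical grader result."""
    accepted: bool
    feedback: str = ""


def evaluator_optimizer(
    task: Task,
    produce: Callable[[Task, List[str]], Output],
    grade: Callable[[Task, Output], Verdict],
    max_rounds: int = 5,  # assumption: cap on producer/grader rounds
) -> Tuple[Output, bool]:
    """Return the last submission and whether the grader accepted it."""
    if max_rounds < 1:
        raise ValueError("max_rounds must be at least 1")
    feedback: List[str] = []
    for _ in range(max_rounds):
        submission = produce(task, feedback)
        verdict = grade(task, submission)
        if verdict.accepted:
            return submission, True
        # Keep all feedback so the producer sees every earlier rejection.
        feedback.append(verdict.feedback)
    return submission, False


def produce_title(text: str, feedback: List[str]) -> str:
    """Stub producer: drops one trailing word per rejection so far."""
    words = text.split()
    return " ".join(words[: max(1, len(words) - len(feedback))])


def grade_title(text: str, title: str) -> Verdict:
    """Stub grader: accepts titles of at most 20 characters."""
    if len(title) <= 20:
        return Verdict(True)
    return Verdict(False, f"too long: {len(title)} characters")


result = evaluator_optimizer(
    "Workflows and agents for CAD modeling", produce_title, grade_title
)
print(result)  # ('Workflows and agents', True)
```

Returning the last submission with a flag, rather than raising an error, lets the caller decide whether a near miss is good enough to show the user.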

Why Learn Workflow Patterns

Identifying different workflows gives you a set of repeatable recipes for implementing your own features. The evaluator-optimizer is one pattern that has worked well for other engineers, so consider using it in your own app!

Remember, naming a pattern doesn't build anything on its own: you still have to write the code that implements it. What the pattern gives you is a proven structure to start from, which makes it worth understanding and applying to your own projects.