Anthropic apps: Claude Code and computer use

Lesson 57 · 2 min

In this module, we'll explore two applications built by Anthropic: Claude Code and Computer Use. Both are useful tools on their own, and both are working examples of AI agents in action. Understanding how they work will give you a solid foundation for building your own agents later.

Our Plan

[Figure: three-stage plan. Claude Code, then Computer Use, then Agents, with each stage described below.]

We'll follow a progression that builds your understanding step by step:

  • Claude Code - Start with this agentic coding assistant that runs in your terminal
  • Computer Use - Explore this set of tools that lets Claude interact with desktop applications
  • Agents - Understand what makes these applications successful as agents

Claude Code

Claude Code is a terminal-based coding assistant. Think of it as having Claude available right in your command line, ready to:

  • Edit files and fix bugs
  • Answer coding questions
  • Help with development workflows
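
To make "edit files and fix bugs" concrete, here is a minimal sketch of the kind of file-editing tool a coding assistant could call. It is not Claude Code's actual implementation: the function `edit_file`, the file `calc.py`, and the rule that the old text must match exactly once are all assumptions made for illustration.

```python
import tempfile
from pathlib import Path


def edit_file(path: Path, old: str, new: str) -> str:
    """Hypothetical edit tool: replace exactly one occurrence of `old` with `new`."""
    text = path.read_text()
    count = text.count(old)
    if count != 1:
        # Refuse missing or ambiguous matches and report why.
        return f"error: expected 1 match, found {count}"
    path.write_text(text.replace(old, new))
    return "ok"


with tempfile.TemporaryDirectory() as tmp:
    source = Path(tmp) / "calc.py"  # hypothetical file with a sign bug
    source.write_text("def add(a, b):\n    return a - b\n")
    status = edit_file(source, "a - b", "a + b")
    fixed = source.read_text()
    # The buggy text is gone now, so repeating the edit finds no match.
    retry = edit_file(source, "a - b", "a + b")

print(status)  # ok
print(retry)   # error: expected 1 match, found 0
```

Returning an error message instead of raising an exception lets the model read what went wrong and try a different edit.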

We'll walk through the complete setup process and then use Claude Code on a small sample project so you can see exactly how it operates in practice.

Computer Use

Computer Use extends Claude's reach beyond the terminal. It's a collection of tools that let Claude interact with a full desktop environment. This means Claude can:

  • Access websites and browse the internet
  • Interact with desktop applications
  • Perform tasks that require visual interface navigation

Compared to text-only interactions, this opens up tasks that can only be completed through a graphical interface.
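
One way to picture visual interface navigation is as a loop: look at the screen, choose an action, perform it, and look again. The sketch below simulates that loop and is not the Computer Use API. `FakeDesktop`, `choose_action`, the action names, the click coordinates, and the address `example.com` are all assumptions, and a short text label stands in for a real screenshot.

```python
class FakeDesktop:
    """Hypothetical stand-in for a desktop; the screen is a text label, not an image."""

    def __init__(self):
        self.screen = "desktop"

    def screenshot(self):
        return self.screen

    def click(self, x, y):
        # Assumption: the browser icon sits at (40, 60).
        if self.screen == "desktop" and (x, y) == (40, 60):
            self.screen = "browser"

    def type_text(self, text):
        # Typing an address into the browser loads that page.
        if self.screen == "browser":
            self.screen = f"page:{text}"


def choose_action(screen, url):
    """Hypothetical stub for the model: map the current screen to the next action."""
    if screen == "desktop":
        return ("click", (40, 60))
    if screen == "browser":
        return ("type_text", (url,))
    return None  # nothing left to do


def navigate(desktop, url, max_steps=10):
    actions = []
    for _ in range(max_steps):  # cap the loop so it cannot run forever
        action = choose_action(desktop.screenshot(), url)
        if action is None:
            break
        name, args = action
        getattr(desktop, name)(*args)  # perform the action on the desktop
        actions.append(name)
    return actions


desktop = FakeDesktop()
actions = navigate(desktop, "example.com")
print(actions)         # ['click', 'type_text']
print(desktop.screen)  # page:example.com
```

Taking a fresh screenshot before every action means each decision is based on what the screen shows now, not on what the previous action was expected to do.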

Why These Matter for Agents

Claude Code and Computer Use both make good case studies for understanding agents. They demonstrate four principles that make agents effective:

  • Tool integration and usage
  • Multi-step task execution
  • Environmental interaction
  • Autonomous problem-solving
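
These principles can be sketched together as a small agent loop. This is an illustration under stated assumptions, not how either application is built: the tools (`read_file`, `write_file`, `run_check`), the in-memory `files` dictionary, and `stub_model`, which replaces a real call to Claude with hard-coded rules, are all hypothetical.

```python
# Environment: a hypothetical in-memory project containing one bug.
files = {"calc.py": "def add(a, b):\n    return a - b\n"}


def read_file(name):
    return files[name]


def write_file(name, text):
    files[name] = text
    return "written"


def run_check(name):
    # Execute the file and check that add(2, 3) returns 5.
    namespace = {}
    exec(files[name], namespace)
    return "pass" if namespace["add"](2, 3) == 5 else "fail"


# Tool integration: the model refers to tools by name.
TOOLS = {"read_file": read_file, "write_file": write_file, "run_check": run_check}


def stub_model(history):
    """Hypothetical stand-in for Claude: pick the next tool from the last result."""
    if not history:
        return ("run_check", {"name": "calc.py"})
    tool, result = history[-1]
    if tool == "run_check":
        # Stop once the check passes; otherwise inspect the file.
        return None if result == "pass" else ("read_file", {"name": "calc.py"})
    if tool == "read_file":
        fixed = result.replace("a - b", "a + b")
        return ("write_file", {"name": "calc.py", "text": fixed})
    return ("run_check", {"name": "calc.py"})  # verify after writing


def run_agent(model, max_steps=10):
    history = []
    for _ in range(max_steps):  # multi-step execution with a step limit
        call = model(history)
        if call is None:  # the model, not the loop, decides the task is done
            break
        tool, kwargs = call
        history.append((tool, TOOLS[tool](**kwargs)))
    return history


history = run_agent(stub_model)
print([tool for tool, _ in history])
# ['run_check', 'read_file', 'write_file', 'run_check']
```

The loop itself contains no task logic. It only runs tools and feeds the results back, which leaves the choice of each next step to the model.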

By examining Claude Code and Computer Use as real-world implementations, you'll see what makes them successful and can apply those lessons when you build your own agents.

Let's start with the setup process for Claude Code in the next section.