The first line of your prompt is the most important part of your request. It sets the stage for everything that follows, and getting it right can dramatically improve your results.

Being Clear and Direct

When writing that first line, focus on two principles: clarity and directness. Use simple language that leaves no doubt about what you want Claude to do.

[Figure: Side-by-side rules for clear prompts and direct prompts, each with a weak prompt and a better one, described below.]

Clear Communication

To be "clear," you should:

  • Use simple language that anyone can understand
  • State exactly what you want without beating around the bush
  • Lead with a straightforward statement of Claude's task

Instead of something vague like "I need to know about those things people put on their roofs that use sun - those solar panel things, I think they're called," state the task plainly: "Write three paragraphs about how solar panels work."
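
If you review many prompts, a rough automated check can help you spot vague wording. Here is a minimal sketch that scans a prompt for filler phrases, using the two solar panel prompts as input. The phrase list and the function name find_vague_phrases are hypothetical, chosen only for illustration.

```python
# Assumption: a small, hypothetical list of filler phrases (not exhaustive).
VAGUE_PHRASES = ["i think", "i need to know", "those things", "sort of", "kind of"]


def find_vague_phrases(prompt: str) -> list[str]:
    """Hypothetical helper: return the filler phrases found in the prompt, ignoring case."""
    lowered = prompt.lower()
    return [phrase for phrase in VAGUE_PHRASES if phrase in lowered]


vague_prompt = (
    "I need to know about those things people put on their roofs that use sun"
    " - those solar panel things, I think they're called"
)
clear_prompt = "Write three paragraphs about how solar panels work."

print(find_vague_phrases(vague_prompt))  # ['i think', 'i need to know', 'those things']
print(find_vague_phrases(clear_prompt))  # []
```

An empty result does not prove a prompt is clear; it only means none of the listed phrases appeared.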

Direct Instructions

Being "direct" is about how you structure your request:

  • Use instructions, not questions
  • Start with direct action verbs like "Write," "Create," or "Generate"

Rather than asking "I was reading about renewable energy and geothermal energy sounds neat. What countries use it?", try: "Identify three countries that use geothermal energy. Include generation stats for each."
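
Both rules for directness are simple enough to check mechanically. The sketch below tests whether a prompt's first line starts with an action verb and does not end in a question mark. The function name is_direct is hypothetical, and the verb set is an assumption limited to the verbs used in this lesson's examples.

```python
# Assumption: only the action verbs that appear in this lesson; extend as needed.
ACTION_VERBS = {"write", "create", "generate", "identify"}


def is_direct(prompt: str) -> bool:
    """Hypothetical helper: True if the first line is an instruction, not a question."""
    lines = prompt.strip().splitlines()
    if not lines:
        return False  # an empty prompt gives no instruction
    first_line = lines[0].strip()
    # Drop surrounding punctuation so "Write:" still matches "write".
    first_word = first_line.split()[0].strip(".,:;").lower()
    return first_word in ACTION_VERBS and not first_line.endswith("?")


question = (
    "I was reading about renewable energy and geothermal energy sounds neat."
    " What countries use it?"
)
instruction = (
    "Identify three countries that use geothermal energy."
    " Include generation stats for each."
)

print(is_direct(question))     # False
print(is_direct(instruction))  # True
```

Treat this as a quick heuristic: a good instruction that opens with a verb outside the set would still be marked False.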

Putting It Into Practice

Let's see this technique in action. We start with a weak prompt that simply asks "What should this person eat?" and rewrite it to be clear and direct.

The improved version becomes: "Generate a one-day meal plan for an athlete that meets their dietary restrictions."

This revision immediately tells Claude:

  • What action to take (generate)
  • What to create (a meal plan)
  • Key constraints (one day, for an athlete, meeting dietary restrictions)
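
In code, this could mean fixing the task statement as the first line and placing any supporting details beneath it. Here is a minimal sketch of that layout. The build_prompt function, the detail fields, and their values are all hypothetical; only the opening line comes from the example above.

```python
TASK = "Generate a one-day meal plan for an athlete that meets their dietary restrictions."


def build_prompt(details: dict[str, str]) -> str:
    """Hypothetical helper: put the task first, then list supporting details."""
    detail_lines = [f"- {name}: {value}" for name, value in details.items()]
    return TASK + "\n\n" + "\n".join(detail_lines)


# Assumption: these fields and values are made up for illustration.
athlete = {"Goal": "build muscle", "Dietary restrictions": "vegetarian"}
prompt = build_prompt(athlete)

# Wrap the prompt as a single user message, ready to send to the model.
messages = [{"role": "user", "content": prompt}]
print(prompt)
```

Because the task line is a constant, it stays at the top of the prompt however many details you add.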

Results Matter

This simple change can significantly improve performance. In our example, the evaluation score jumped from 2.32 to 3.92, a substantial gain from rewriting only the opening line.
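
To put those two scores in perspective, this short sketch computes the absolute and relative gain. The variable names are hypothetical, and the percentage assumes the scores can be compared as a ratio, which depends on the grading scale.

```python
score_before = 2.32  # weak prompt
score_after = 3.92   # clear and direct prompt

absolute_gain = score_after - score_before
# Assumption: the scoring scale makes a ratio of scores meaningful.
relative_gain = absolute_gain / score_before

print(f"Absolute gain: {absolute_gain:.2f}")  # Absolute gain: 1.60
print(f"Relative gain: {relative_gain:.0%}")  # Relative gain: 69%
```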

The key takeaway is that Claude responds best when you treat it as a capable assistant who needs clear direction, not someone who has to guess what you want. Open with a direct action verb and be specific about the task, and you should see better results right away.