When working with Claude, one of the most effective ways to improve your results is to be specific about what you want. Instead of leaving the details to the model's interpretation, you can provide clear guidelines or steps that direct Claude toward the output you're looking for.

Think about it this way: if you ask Claude to "write a short story about a character who discovers a hidden talent," Claude could go in countless directions. The story might be 200 words or 2,000 words. It might have one character or five. The talent, and the way the character discovers it, could be almost anything.

[Figure: The short story prompt labeled "Not Great" beside a "Better!" version that adds three numbered guidelines.]

Specific guidelines give Claude a clearer target to aim for. They narrow the range of acceptable answers, which improves both the consistency and the quality of the output.

Two Types of Guidelines

There are two main approaches to being specific in your prompts, and you'll often see them used together in professional applications.

[Figure: The same short story prompt twice, once with a list of qualities the output should have and once with four steps to follow.]

Output Quality Guidelines

The first type lists the qualities your output should have. These guidelines help you control:

  • Length of the response
  • Structure and format
  • Specific attributes or elements to include
  • Tone or style requirements

For example, you might specify that a story should be under 1,000 words, include a clear action that reveals the character's talent, and feature at least one supporting character.
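
Here is a minimal sketch of how those three qualities could be turned into a prompt. The helper `with_guidelines` is hypothetical and the exact layout is an assumption; the code only builds the prompt text and does not call any API.

```python
# Hypothetical helper: appends a numbered list of output qualities to a task.
def with_guidelines(task: str, guidelines: list[str]) -> str:
    numbered = "\n".join(
        f"{i}. {text}" for i, text in enumerate(guidelines, start=1)
    )
    # Assumed layout: task, blank line, "Guidelines:" label, numbered list.
    return f"{task}\n\nGuidelines:\n{numbered}"


prompt = with_guidelines(
    "Write a short story about a character who discovers a hidden talent.",
    [
        "Keep the story under 1,000 words",
        "Include a clear action that reveals the character's talent",
        "Feature at least one supporting character",
    ],
)
print(prompt)
```

Keeping the guidelines in a list makes it easy to add or remove one at a time and see how the output changes.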

Process Steps

The second type provides specific steps for Claude to follow. This approach is particularly useful when you want Claude to think through a problem systematically or consider multiple perspectives before arriving at a final answer.

Instead of having Claude jump straight to writing, you might ask it to:

  1. Brainstorm three talents that would create dramatic tension
  2. Pick the most interesting talent
  3. Outline a pivotal scene that reveals the talent
  4. Brainstorm supporting character types that could increase the impact
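
The steps above can be sketched as a prompt like the one below. Because the reply may now include brainstorming as well as the story, this sketch also asks for a marker before the final text. The `FINAL STORY:` marker, the `extract_story` helper, and the sample reply are assumptions for illustration, not real model output.

```python
STEPS = [
    "Brainstorm three talents that would create dramatic tension",
    "Pick the most interesting talent",
    "Outline a pivotal scene that reveals the talent",
    "Brainstorm supporting character types that could increase the impact",
]
MARKER = "FINAL STORY:"  # Assumed marker; any distinctive string would do.

numbered = "\n".join(f"{i}. {step}" for i, step in enumerate(STEPS, start=1))
prompt = (
    "Write a short story about a character who discovers a hidden talent.\n\n"
    f"Follow these steps:\n{numbered}\n\n"
    f"When you finish the steps, write {MARKER} and then the story."
)


# Hypothetical helper: drops the planning text that precedes the marker.
def extract_story(reply: str) -> str:
    _, found, story = reply.partition(MARKER)
    # If the marker is missing, return the whole reply instead.
    return story.strip() if found else reply.strip()


# Made-up stand-in for a model reply.
sample_reply = "Planning notes...\nFINAL STORY:\nOnce upon a time."
print(extract_story(sample_reply))  # Once upon a time.
```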

Real-World Impact

Specificity makes a measurable difference. In a test of a meal planning prompt, adding guidelines raised the evaluation score from 3.92 to 7.86, slightly more than double, simply by telling Claude exactly which elements to include. The prompt gained this block:

Guidelines:
1. Include accurate daily calorie amount
2. Show protein, fat, and carb amounts
3. Specify when to eat each meal
4. Use only foods that fit restrictions
5. List all portion sizes in grams
6. Keep budget-friendly if mentioned
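
As a sketch, those six guidelines can stay fixed while the details of each request change. The task wording, the `meal_plan_prompt` function, its `goal` and `restrictions` parameters, and the sample values are hypothetical; this is not the prompt used in the test.

```python
GUIDELINES = """Guidelines:
1. Include accurate daily calorie amount
2. Show protein, fat, and carb amounts
3. Specify when to eat each meal
4. Use only foods that fit restrictions
5. List all portion sizes in grams
6. Keep budget-friendly if mentioned"""


# Hypothetical template: the task wording and both inputs are assumptions.
def meal_plan_prompt(goal: str, restrictions: str) -> str:
    return (
        "Generate a one-day meal plan.\n\n"
        f"Goal: {goal}\n"
        f"Dietary restrictions: {restrictions}\n\n"
        f"{GUIDELINES}"
    )


# Example values chosen only for illustration.
prompt = meal_plan_prompt("maintain weight", "vegetarian")
print(prompt)
```

Note that guideline 4 depends on the input: Claude can only respect restrictions that the prompt actually states.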

When to Use Each Approach

Here's a practical guide to choosing between the two:

Use Output Guidelines Almost Always

You should include quality guidelines in almost every prompt you write. They're your safety net for getting consistent, useful results.
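
A concrete guideline also gives you something to check afterward. This minimal sketch tests the story's "under 1,000 words" rule. The `meets_word_limit` helper is hypothetical, and counting words by splitting on whitespace is an assumption.

```python
# Hypothetical check for a length guideline such as "under 1,000 words".
def meets_word_limit(text: str, limit: int = 1000) -> bool:
    # Assumption: a word is any run of non-whitespace characters.
    return len(text.split()) < limit


print(meets_word_limit("word " * 999))   # True
print(meets_word_limit("word " * 1000))  # False
```

A vague request like "keep it short" cannot be checked this way, which is one more reason to state a number.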

Use Process Steps for Complex Problems

Add step-by-step instructions for:

  • Troubleshooting complex problems
  • Decision-making scenarios
  • Critical thinking tasks
  • Any situation where you want Claude to consider multiple angles

[Figure: An example prompt asking for a one-page decision report on a sales team's 30% drop, with five numbered steps to follow.]

For instance, if you ask Claude to analyze why a sales team's performance dropped, guide it through market metrics, industry changes, individual performance, organizational changes, and customer feedback rather than letting it settle on a single potential cause.
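
One way to sketch that prompt is to turn each of the five areas into its own step. The areas, the one-page length, and the 30% figure come from the example above; the wording of the task and of each step is an assumption.

```python
# The five areas Claude should examine before settling on a cause.
AREAS = [
    "market metrics",
    "industry changes",
    "individual performance",
    "organizational changes",
    "customer feedback",
]

# Assumed step wording: one numbered step per area.
steps = "\n".join(
    f"{i}. Examine {area} as a possible cause"
    for i, area in enumerate(AREAS, start=1)
)

prompt = (
    "Write a one-page decision report on the sales team's 30% drop.\n\n"
    f"Follow these steps:\n{steps}"
)
print(prompt)
```

Giving each area its own number makes it easier to spot when a reply skips one.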

Combining Both Approaches

Professional prompts often use both techniques: guidelines that control the format and content of the output, plus steps that lead Claude through the problem before it responds.

This combination gives you consistent results and more confidence that Claude considered the important factors before reaching its conclusion.
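
A minimal sketch of the combination might treat guidelines as required and steps as optional. The `build_prompt` function, the section order, and the sample steps and guidelines are assumptions for illustration.

```python
from collections.abc import Sequence


# Hypothetical helper: formats items as "1. ...", "2. ...", one per line.
def number(items: Sequence[str]) -> str:
    return "\n".join(f"{i}. {item}" for i, item in enumerate(items, start=1))


# Hypothetical builder: guidelines are required, steps are optional.
def build_prompt(
    task: str, guidelines: Sequence[str], steps: Sequence[str] = ()
) -> str:
    sections = [task]
    if steps:
        # Assumed order: how to work first, then what the output should be.
        sections.append(f"Follow these steps:\n{number(steps)}")
    sections.append(f"Guidelines:\n{number(guidelines)}")
    return "\n\n".join(sections)


# Sample content, for illustration only.
prompt = build_prompt(
    "Explain why the sales team's performance dropped.",
    guidelines=["Keep it to one page", "End with a recommendation"],
    steps=["Examine market metrics", "Review customer feedback"],
)
print(prompt)
```

For a simple task, leave out `steps` and the prompt contains only the task and its guidelines.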