When building RAG pipelines, you'll quickly discover that semantic search alone doesn't always return the best results. Sometimes you need exact term matches that semantic search might miss. The solution is to pair semantic search with lexical search, using a ranking algorithm called BM25 for the lexical side.

The Problem with Semantic Search Alone

Let's say you're searching for a specific incident ID like "INC-2023-Q4-011" in a document. While semantic search excels at understanding context and meaning, it might return sections that are semantically related but don't actually contain the exact term you're looking for.

For this query, semantic search returned the cybersecurity section (which does contain the incident ID), but it also returned a financial analysis section that doesn't mention the incident at all. This happens because semantic search ranks by conceptual similarity rather than by exact term matches.
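A minimal sketch of this failure mode, assuming similarity is measured with cosine similarity. The section texts, the three-dimensional vectors, and the helper names are all made up for illustration; real embeddings come from a model and have many more dimensions.

```python
import math

INCIDENT_ID = "INC-2023-Q4-011"

# Hypothetical sections: (text, hand-picked vector standing in for an embedding).
sections = {
    "Cybersecurity": ("Response to INC-2023-Q4-011.", [0.9, 0.3, 0.1]),
    "Financial Analysis": ("Quarterly revenue review.", [0.8, 0.5, 0.1]),
    "Software Engineering": ("Patch for INC-2023-Q4-011.", [0.2, 0.1, 0.9]),
}
query_vector = [1.0, 0.3, 0.1]  # hypothetical embedding of the query


def cosine(u, v):
    """Cosine similarity: dot product divided by the product of the lengths."""
    dot = sum(a * b for a, b in zip(u, v))
    norm_u = math.sqrt(sum(a * a for a in u))
    norm_v = math.sqrt(sum(b * b for b in v))
    return dot / (norm_u * norm_v)


# Rank by vector similarity only; the section text is never consulted.
ranked = sorted(
    sections,
    key=lambda name: cosine(query_vector, sections[name][1]),
    reverse=True,
)
top_two = ranked[:2]

for name in top_two:
    print(name, "contains the ID:", INCIDENT_ID in sections[name][0])
```

With these toy vectors, Financial Analysis makes the top two while Software Engineering, which does contain the ID, is left out. Nothing in the ranking step checks whether the ID appears in the text.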

Hybrid Search Strategy

The solution is to run both semantic and lexical searches in parallel, then merge the results. This gives you the best of both worlds:

[Figure: A user question goes to both semantic search (embeddings and a vector database) and lexical search, then the results merge.]

  • Semantic search finds conceptually related content using embeddings
  • Lexical search finds exact term matches using classic text search
  • Merged results combine both approaches for better accuracy
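The flow above can be sketched as follows. The two search functions are hypothetical stubs that return fixed section names, and the merge rule (alternate by rank, drop duplicates) is a simple placeholder rather than the merging method the next step covers.

```python
from concurrent.futures import ThreadPoolExecutor
from itertools import chain, zip_longest


def semantic_search(query):
    # Hypothetical stub for an embedding lookup in a vector database.
    return ["Cybersecurity", "Financial Analysis"]


def lexical_search(query):
    # Hypothetical stub for a BM25 lookup.
    return ["Software Engineering", "Cybersecurity"]


def hybrid_search(query):
    # Submit both searches at once and wait for both to finish.
    with ThreadPoolExecutor(max_workers=2) as pool:
        semantic = pool.submit(semantic_search, query)
        lexical = pool.submit(lexical_search, query)
        rankings = (semantic.result(), lexical.result())

    # Placeholder merge: take the first hit from each list, then the second, and so on.
    interleaved = chain.from_iterable(zip_longest(*rankings))
    # dict.fromkeys drops duplicates while keeping first-seen order.
    return list(dict.fromkeys(hit for hit in interleaved if hit is not None))


merged = hybrid_search("What happened with INC-2023-Q4-011?")
print(merged)  # ['Cybersecurity', 'Software Engineering', 'Financial Analysis']
```

Because neither search depends on the other's output, they can run at the same time instead of one after the other.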

How BM25 Works

BM25 (Best Match 25) is a popular algorithm for lexical search in RAG systems. Here's how it processes a search query:

[Figure: The four BM25 steps for the query "a INC-2023-Q4-011", described step by step below.]

Step 1: Tokenize the query Break the user's question into individual terms. For example, "a INC-2023-Q4-011" becomes ["a", "INC-2023-Q4-011"].

Step 2: Count term frequency See how often each term appears across all your documents. Common words like "a" might appear 5 times, while specific terms like "INC-2023-Q4-011" might appear only once.

Step 3: Weight terms by importance Terms that appear less frequently get higher importance scores. The word "a" gets low importance because it's common, while "INC-2023-Q4-011" gets high importance because it's rare.

Step 4: Find best matches Return documents that contain more instances of the higher-weighted terms.
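One common way to write these steps as a formula is shown here; implementations differ in details such as the exact IDF variant, so treat it as a representative form. The symbols are introduced for illustration: N is the number of documents, n(t) is how many contain term t, f(t, D) is how often t appears in document D, |D| is the length of D, avgdl is the average document length, and k_1 and b are tuning parameters (often k_1 between 1.2 and 2.0 and b = 0.75).

$$
\text{score}(D, Q) = \sum_{t \in Q} \text{IDF}(t) \cdot \frac{f(t, D)\,(k_1 + 1)}{f(t, D) + k_1 \left(1 - b + b \cdot \frac{|D|}{\text{avgdl}}\right)}
$$

$$
\text{IDF}(t) = \ln\left(1 + \frac{N - n(t) + 0.5}{n(t) + 0.5}\right)
$$

Assuming a collection of N = 5 documents where "a" appears in all five and the incident ID appears in one:

$$
\text{IDF}(\text{a}) = \ln\left(1 + \frac{0.5}{5.5}\right) \approx 0.087
\qquad
\text{IDF}(\text{INC-2023-Q4-011}) = \ln\left(1 + \frac{4.5}{1.5}\right) = \ln 4 \approx 1.386
$$

Under that assumption, a match on the incident ID counts roughly 16 times as much as a match on "a".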

Here's how to set up a basic BM25 search system:

python
# Assumes text, chunk_by_section, and BM25Index are already defined
# 1. Chunk your text by sections
chunks = chunk_by_section(text)

# 2. Create a BM25 store and add each chunk as a document
store = BM25Index()
for chunk in chunks:
    store.add_document({"content": chunk})

# 3. Search the store for the top 3 matches
results = store.search("What happened with INC-2023-Q4-011?", 3)

# 4. Print each distance (lower is a better match) and the first 200 characters
for doc, distance in results:
    print(distance, "\n", doc["content"][:200], "\n----\n")
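The snippet above doesn't show chunk_by_section or BM25Index, so here is a minimal sketch of what they could look like. The "## " section marker, the tokenizer, the k1 and b defaults, the exp(-score) conversion from score to distance, and the sample text are all assumptions, so the distances it prints won't match the lesson's output.

```python
import math
import re
from collections import Counter


def chunk_by_section(text):
    # Assumption: every section starts with a "## " heading line.
    return [part.strip() for part in re.split(r"\n(?=## )", text) if part.strip()]


def tokenize(text):
    # Hypothetical helper: lowercase, keeping hyphenated IDs as single tokens.
    return re.findall(r"[a-z0-9]+(?:-[a-z0-9]+)*", text.lower())


class BM25Index:
    def __init__(self, k1=1.5, b=0.75):  # assumed defaults
        self.k1 = k1
        self.b = b
        self.docs = []
        self.term_counts = []      # one Counter of term frequencies per document
        self.doc_freq = Counter()  # number of documents containing each term

    def add_document(self, doc):
        counts = Counter(tokenize(doc["content"]))
        self.docs.append(doc)
        self.term_counts.append(counts)
        self.doc_freq.update(counts.keys())  # each term counted once per document

    def _idf(self, term):
        # Terms found in fewer documents get larger weights.
        n = self.doc_freq[term]
        return math.log(1 + (len(self.docs) - n + 0.5) / (n + 0.5))

    def search(self, query, k):
        if not self.docs:
            return []
        terms = tokenize(query)
        lengths = [sum(counts.values()) for counts in self.term_counts]
        avg_length = (sum(lengths) / len(lengths)) or 1
        scored = []
        for doc, counts, length in zip(self.docs, self.term_counts, lengths):
            # Longer-than-average documents get a larger denominator.
            norm = self.k1 * (1 - self.b + self.b * length / avg_length)
            score = sum(
                self._idf(t) * counts[t] * (self.k1 + 1) / (counts[t] + norm)
                for t in terms
            )
            if score > 0:  # skip documents sharing no terms with the query
                # Assumption: map a higher score to a lower distance.
                scored.append((doc, math.exp(-score)))
        scored.sort(key=lambda pair: pair[1])
        return scored[:k]


# Hypothetical sample document.
text = (
    "## Cybersecurity\nThe team contained INC-2023-Q4-011 within a day.\n"
    "## Financial Analysis\nRevenue grew in a strong quarter.\n"
    "## Software Engineering\n"
    "A patch closed INC-2023-Q4-011. INC-2023-Q4-011 is resolved."
)

store = BM25Index()
for chunk in chunk_by_section(text):
    store.add_document({"content": chunk})

results = store.search("What happened with INC-2023-Q4-011?", 3)
for doc, distance in results:
    print(distance, "\n", doc["content"][:200], "\n----\n")
```

On this sample, Software Engineering ranks first because it mentions the ID twice, Cybersecurity ranks second, and Financial Analysis is dropped because it shares no terms with the query.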

For an ID lookup like this one, you'll get much better results than with semantic search alone. BM25 prioritizes sections that actually contain your search terms, especially rare terms like incident IDs.

[Figure: BM25 search output listing Software Engineering at about 0.27, Cybersecurity Analysis at 0.33, and Methodology at 0.94.]

The numbers are distances, so lower means a better match. Notice that the results now rank the Software Engineering and Cybersecurity sections first, and both of them contain the incident ID you're searching for.

Why This Works Better

BM25 excels at finding exact matches because it:

  • Gives higher weight to rare, specific terms
  • Gives very little weight to common words that don't add search value
  • Focuses on term frequency rather than semantic meaning
  • Works especially well for technical terms, IDs, and specific phrases
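The advantage with IDs depends on the tokenizer keeping each ID whole. This small sketch compares two hypothetical tokenizers on a made-up finance sentence; the function names and regular expressions are assumptions chosen for illustration.

```python
import re


def split_on_punctuation(text):
    # Hypothetical tokenizer that breaks an ID apart at each hyphen.
    return re.findall(r"[a-z0-9]+", text.lower())


def keep_ids_whole(text):
    # Hypothetical tokenizer that treats hyphen-joined parts as one token.
    return re.findall(r"[a-z0-9]+(?:-[a-z0-9]+)*", text.lower())


def shared_terms(tokenizer, query, document):
    # Only terms present in both can contribute to a lexical score.
    return sorted(set(tokenizer(query)) & set(tokenizer(document)))


query = "INC-2023-Q4-011"
finance = "Revenue for Q4 2023 rose."  # made-up text with no incident ID

print(shared_terms(split_on_punctuation, query, finance))  # ['2023', 'q4']
print(shared_terms(keep_ids_whole, query, finance))        # []
```

Splitting the ID turns one rare term into several fragments, such as "2023" and "q4", that unrelated sections can match.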

The key insight is that the two search methods have complementary strengths. Semantic search captures context and meaning, while lexical search catches the exact term matches that embeddings can miss. Combining them gives you a search system that handles both conceptual queries and specific lookups.

In the next step, you'll learn how to merge results from both search systems to create a unified hybrid search experience.