Chaining workflows might seem obvious at first, but they're one of the most useful patterns you'll encounter when working with Claude. Chaining is especially valuable for complex tasks or long prompts that Claude struggles to handle consistently.

What is Workflow Chaining?

A chaining workflow breaks down a large, complex task into smaller, sequential subtasks. Instead of asking Claude to do everything at once, you split the work into focused steps that build on each other.
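
At its core, a chain is a loop that feeds each step's output into the next step. Here's a minimal sketch, assuming every step takes and returns a string. The names run_chain, outline, draft, and polish are hypothetical, and the steps only wrap their input in a label so the order of execution is visible.

```python
from typing import Callable, Sequence

# Assumption: each step takes the previous output and returns a new string.
Step = Callable[[str], str]


def run_chain(initial_input: str, steps: Sequence[Step]) -> str:
    """Run the steps in order, passing each output to the next step."""
    result = initial_input
    for step in steps:
        result = step(result)
    return result


# Hypothetical stand-ins: in a real chain each might be one focused Claude request.
def outline(topic: str) -> str:
    return f"outline({topic})"


def draft(outline_text: str) -> str:
    return f"draft({outline_text})"


def polish(draft_text: str) -> str:
    return f"polish({draft_text})"


final = run_chain("caching", [outline, draft, polish])
print(final)  # polish(draft(outline(caching)))
```

Each step sees only the output of the step before it, which is what keeps the individual requests small.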

Here's a practical example: imagine you're building a social media marketing tool that creates and posts videos automatically. Rather than asking Claude to handle everything in one massive prompt, you could break it down like this:

  • Find related trending topics on Twitter
  • Select the most interesting topic (using Claude)
  • Research the topic (using Claude)
  • Write a script for a short-form video (using Claude)
  • Use an AI avatar and text-to-speech to create a video
  • Post the video to social media
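
The six steps above could be wired together roughly as follows. This is a sketch under assumptions: ask_claude stands in for whatever function sends one prompt to Claude and returns the reply text, and fetch_trending_topics, render_video, and post_video are hypothetical stubs rather than real APIs. The prompt wording and canned replies are illustrative.

```python
from typing import Callable

# Assumption: a function that sends one prompt to Claude and returns its text.
AskClaude = Callable[[str], str]


def fetch_trending_topics(niche: str) -> list[str]:
    """Hypothetical stub for a Twitter trends lookup."""
    return [f"{niche} tip", f"{niche} news"]


def render_video(script: str) -> str:
    """Hypothetical stub for the avatar and text-to-speech step."""
    return f"video[{script}]"


def post_video(video: str) -> str:
    """Hypothetical stub for publishing to social media."""
    return f"posted:{video}"


def make_and_post_video(niche: str, ask_claude: AskClaude) -> str:
    topics = fetch_trending_topics(niche)  # step 1, no LLM
    topic = ask_claude(  # step 2
        "Pick the most interesting topic. Reply with the topic only.\n"
        + "\n".join(topics)
    )
    notes = ask_claude(f"Write research notes on this topic: {topic}")  # step 3
    script = ask_claude(  # step 4
        f"Write a short-form video script from these notes:\n{notes}"
    )
    video = render_video(script)  # step 5, no LLM
    return post_video(video)  # step 6, no LLM


# Fake model with canned replies so the sketch runs offline.
prompts: list[str] = []
replies = iter(["fitness tip", "NOTES", "SCRIPT"])


def fake_claude(prompt: str) -> str:
    prompts.append(prompt)
    return next(replies)


result = make_and_post_video("fitness", fake_claude)
print(result)  # posted:video[SCRIPT]
```

Only three of the six steps call Claude, and each of those prompts carries just the output of the previous step.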

Why Chain Instead of One Big Prompt?

You might wonder why you shouldn't just combine all the Claude tasks into a single prompt. The key benefit of chaining is focus: when you give Claude one specific task at a time, it can concentrate on doing that task well rather than juggling multiple requirements simultaneously.

Chaining lets you:

  • Split a large task into smaller subtasks that can't run in parallel because each depends on the previous one's output
  • Optionally run non-LLM processing between tasks
  • Keep Claude focused on one aspect of the overall task
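
To make the non-LLM processing concrete, here's a small sketch of ordinary code sitting between two Claude requests. It assumes the first request returned candidate topics one per line; clean_topics, the sample reply, and the list of already-posted topics are hypothetical.

```python
def clean_topics(raw_reply: str, already_posted: list[str]) -> list[str]:
    """Strip bullet markers, then drop blanks, duplicates, and used topics."""
    seen = {topic.lower() for topic in already_posted}
    kept = []
    for line in raw_reply.splitlines():
        topic = line.strip().lstrip("-*• ").strip()
        if topic and topic.lower() not in seen:
            seen.add(topic.lower())  # case-insensitive de-duplication
            kept.append(topic)
    return kept


# Hypothetical reply from the first Claude request.
raw_reply = "- Rust async\n- rust async\n- WebAssembly\n\n- Edge caching"
topics = clean_topics(raw_reply, already_posted=["WebAssembly"])
print(topics)  # ['Rust async', 'Edge caching']

# The next request receives only the cleaned list.
next_prompt = "Pick the most interesting topic:\n" + "\n".join(topics)
```

Handling de-duplication in code makes that rule deterministic and removes one requirement from the next prompt.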

The Long Prompt Problem

Here's where chaining becomes really valuable. You'll often encounter situations where you need Claude to write content with many specific constraints. Let's say you want Claude to write a technical article, and you specify that it should:

  • Not mention that it's written by an AI
  • Avoid using emojis
  • Skip clichéd or overly casual language
  • Write in a professional, technical tone

Even with all these constraints clearly stated, Claude might still produce content that violates some of your rules. You might get back an article that still uses emojis, mentions AI authorship, or sounds unprofessional.
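
Some of these violations can be detected with plain code. The sketch below is a rough heuristic rather than a complete checker: the phrase lists are hypothetical, the emoji ranges cover many common emojis but not all of them, and overall tone isn't checked at all.

```python
import re

# Assumption: two Unicode ranges that contain many, but not all, emojis.
EMOJI = re.compile("[\U0001F300-\U0001FAFF\u2600-\u27BF]")
# Hypothetical phrases that reveal AI authorship.
AI_MENTION = re.compile(
    r"\b(as an ai|i am an ai|i'm an ai|written by an ai)\b", re.IGNORECASE
)
# Hypothetical list of clichés to flag.
CLICHES = ["game changer", "deep dive"]


def find_violations(article: str) -> list[str]:
    """Return a description of each constraint the article appears to break."""
    violations = []
    if AI_MENTION.search(article):
        violations.append("mentions AI authorship")
    if EMOJI.search(article):
        violations.append("contains emoji")
    lowered = article.lower()
    violations += [f"cliché: {phrase}" for phrase in CLICHES if phrase in lowered]
    return violations


sample = "As an AI, I think caching is a game changer \U0001F680"
found = find_violations(sample)
print(found)  # ['mentions AI authorship', 'contains emoji', 'cliché: game changer']
```

Running a check like this over several generations shows which rules the long prompt drops most often.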

The Chaining Solution

Instead of fighting with one massive prompt, use a two-step chaining approach:

Step 1: Send your initial prompt and accept that the first result might not be perfect. Claude will generate an article, but it might violate some of your constraints.

Step 2: Make a follow-up request that focuses specifically on fixing the issues. Provide the article Claude just wrote and give it targeted revision instructions:

Revise the article provided below. Follow these steps to rewrite the article: 1. Identify any location where the text identifies the author as an AI and remove them 2. Find and remove all emojis 3. Locate any cringey writing and replace it with text that would be written by a technical writer

This approach works because Claude can focus entirely on the revision task rather than trying to balance content creation with constraint adherence.
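
The two steps can be sketched in a few lines. The revision instructions are adapted from the prompt above; everything else is an assumption: ask_claude is a hypothetical function that sends one prompt and returns the reply text, and the article tags are one possible way to separate the draft from the instructions.

```python
from typing import Callable

REVISION_PROMPT = """Revise the article provided below. Follow these steps to rewrite the article:
1. Find every place where the text identifies the author as an AI and remove it
2. Find and remove all emojis
3. Locate any cringey writing and replace it with text a technical writer would write

<article>
{article}
</article>"""


def write_article(initial_prompt: str, ask_claude: Callable[[str], str]) -> str:
    """Draft with the full prompt, then revise in a separate request."""
    draft = ask_claude(initial_prompt)  # step 1: may violate some constraints
    return ask_claude(REVISION_PROMPT.format(article=draft))  # step 2: revise only


# Fake model with hypothetical canned replies so the sketch runs offline.
sent: list[str] = []
canned = iter(["As an AI, I love caching \U0001F680", "Caching reduces read latency."])


def fake_claude(prompt: str) -> str:
    sent.append(prompt)
    return next(canned)


article = write_article("Write a technical article about caching.", fake_claude)
print(article)  # Caching reduces read latency.
```

In a real application, ask_claude could wrap a call to the Messages API and return the text of the response. Note that the second request contains the draft and the revision steps but not the original writing prompt.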

When to Use Chaining

Chaining workflows are particularly useful when:

  • You have complex tasks with multiple requirements
  • Claude consistently ignores some constraints in long prompts
  • You need to process or validate outputs between steps
  • You want to keep each interaction focused and manageable
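
Validating between steps also lets you skip a revision request when the output is already acceptable. Here's one possible shape for that, as a minimal sketch: generate_with_check, ask_claude, the word-limit rule, and the cap of two revisions are all hypothetical choices.

```python
from typing import Callable


def generate_with_check(
    prompt: str,
    ask_claude: Callable[[str], str],  # hypothetical: prompt in, reply text out
    find_problems: Callable[[str], list[str]],
    max_revisions: int = 2,  # assumed cap so the loop always ends
) -> str:
    """Generate text, then request revisions only while validation fails."""
    text = ask_claude(prompt)
    for _ in range(max_revisions):
        problems = find_problems(text)
        if not problems:
            return text
        text = ask_claude(
            "Fix these problems: " + "; ".join(problems) + f"\n\nText:\n{text}"
        )
    if find_problems(text):
        raise ValueError("Output still fails validation after all revisions")
    return text


def over_word_limit(text: str) -> list[str]:
    """Hypothetical rule: at most five words."""
    return ["use at most 5 words"] if len(text.split()) > 5 else []


# Canned replies: the first is too long, the second passes.
replies = iter(["one two three four five six seven", "one two three"])
tagline = generate_with_check(
    "Write a tagline.", lambda prompt: next(replies), over_word_limit
)
print(tagline)  # one two three
```

Raising an error after the last attempt keeps an invalid result from flowing silently into the next step of the chain.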

While chaining might seem like extra work, it often produces better results than trying to cram everything into a single prompt. The key is recognizing when a task is complex enough to benefit from being broken down into focused, sequential steps.