When Claude answers questions based on documents you provide, users might assume it's just drawing on its training data. But what if Claude could show exactly where it found each piece of information? That's where citations come in: they let Claude point to the specific passages in your source documents that support its answer.

Why Citations Matter

Imagine asking Claude how Earth's atmosphere formed and getting a detailed answer. Without citations, users have no easy way to verify the information, or even to tell that Claude is drawing on a specific document you provided. Citations solve this transparency problem by creating a clear trail from Claude's response back to your source material.

Enabling Citations

To enable citations, modify the document block in your message by adding two fields, title and citations:

python
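import base64

# A "base64" source expects a base64-encoded string, not raw bytes
with open("earth.pdf", "rb") as f:
    file_bytes = base64.standard_b64encode(f.read()).decode("utf-8")

document_block = {
    "type": "document",
    "source": {
        "type": "base64",
        "media_type": "application/pdf",
        "data": file_bytes,
    },
    "title": "earth.pdf",  # Readable name echoed back in each citation
    "citations": {"enabled": True},  # Turns citations on for this document
}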

The title field gives your document a readable name that Claude's citations refer back to, while "citations": {"enabled": True} is the setting that tells Claude to report where it found each piece of information.
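
A document block is sent alongside the user's question inside a single message. Here is a minimal sketch of that assembly for one or more PDFs; the helper name build_cited_message, its parameters, and the placeholder bytes are hypothetical, chosen only for illustration.

```python
import base64


def build_cited_message(pdfs: dict, question: str) -> dict:
    """Hypothetical helper: pair citation-enabled PDFs with a question.

    pdfs maps a readable title to the raw bytes of that PDF.
    """
    content = []
    for title, raw_bytes in pdfs.items():
        content.append({
            "type": "document",
            "source": {
                "type": "base64",
                "media_type": "application/pdf",
                # Encode the raw bytes and convert them to a JSON-safe string
                "data": base64.standard_b64encode(raw_bytes).decode("utf-8"),
            },
            "title": title,
            "citations": {"enabled": True},
        })
    # The question goes last, after all of the documents
    content.append({"type": "text", "text": question})
    return {"role": "user", "content": content}


# Placeholder bytes stand in for the contents of a real PDF file
message = build_cited_message(
    {"earth.pdf": b"%PDF-1.4 placeholder"},
    "How did Earth's atmosphere form?",
)
```

You would then include this message in the messages list of your API request. Building every document block in one loop keeps the citations setting consistent across all of them.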

Understanding Citation Structure

When citations are enabled, Claude's response has more structure. Instead of a single piece of text, you get a sequence of text blocks, and each block that makes a claim drawn from your document carries a list of citations supporting it.

For a PDF, each citation contains several key fields:

  • cited_text - The exact text from your document that supports Claude's statement
  • document_index - Which document Claude is referencing, counting from 0 (useful when you provide multiple documents)
  • document_title - The title you assigned to the document
  • start_page_number - The page where the cited text begins, counting from 1
  • end_page_number - The page where the cited range ends (exclusive, so a citation on page 3 alone runs from 3 to 4)
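
To see how these fields fit together, here is a rough sketch that pairs each claim with a readable source label. The sample content is invented for illustration (it is not real API output), the helpers page_label and list_sources are hypothetical, and the sketch assumes the response blocks are plain dictionaries with an exclusive end_page_number.

```python
# Invented sample shaped like the content of a cited response
content = [
    {"type": "text", "text": "According to the document, "},
    {
        "type": "text",
        "text": "volcanic gases shaped the early atmosphere",
        "citations": [{
            "type": "page_location",
            "cited_text": "Volcanoes released gases.",
            "document_index": 0,
            "document_title": "earth.pdf",
            "start_page_number": 3,
            "end_page_number": 4,
        }],
    },
    {"type": "text", "text": "."},
]


def page_label(citation: dict) -> str:
    """Hypothetical helper: format the title and page range of a citation."""
    first = citation["start_page_number"]
    # Assumption: the end page is exclusive, so subtract one for display
    last = citation["end_page_number"] - 1
    pages = f"p. {first}" if last <= first else f"pp. {first}-{last}"
    return f"{citation['document_title']}, {pages}"


def list_sources(blocks: list) -> list:
    """Hypothetical helper: return one (claim, label) pair per citation."""
    return [
        (block["text"], page_label(citation))
        for block in blocks
        # Connecting text may have no citations, so fall back to an empty list
        for citation in block.get("citations") or []
    ]


for claim, label in list_sources(content):
    print(f"{claim} [{label}]")
# volcanic gases shaped the early atmosphere [earth.pdf, p. 3]
```

If you work with SDK response objects rather than dictionaries, the same fields should be available as attributes instead of keys.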

Building User Interfaces with Citations

Citations are most useful when your interface surfaces them. For example, you can add a marker after each cited claim that users hover over to see the passage the information came from.

This creates a transparent experience where users can:

  • See that Claude's answers are grounded in actual source material
  • Verify the information by checking the original document
  • Understand the context around each cited piece of information
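
One simple way to build hover markers is to render each citation as a numbered superscript whose HTML title attribute holds the source passage, which browsers typically show as a tooltip. This is a minimal sketch rather than a full interface; render_with_citations and the sample blocks are hypothetical.

```python
import html


def render_with_citations(blocks: list) -> str:
    """Hypothetical helper: render text blocks as HTML with hover markers."""
    parts = []
    marker = 0
    for block in blocks:
        # Escape model output so it cannot inject markup into the page
        parts.append(html.escape(block["text"]))
        for citation in block.get("citations") or []:
            marker += 1
            tooltip = f"{citation['document_title']}: {citation['cited_text']}"
            # html.escape also escapes quotes, keeping the attribute intact
            parts.append(f'<sup title="{html.escape(tooltip)}">[{marker}]</sup>')
    return "<p>" + "".join(parts) + "</p>"


# Invented sample blocks, trimmed to the fields this sketch reads
sample_blocks = [
    {
        "text": "Volcanic gases shaped the early atmosphere",
        "citations": [{
            "document_title": "earth.pdf",
            "cited_text": "Volcanoes released gases.",
        }],
    },
    {"text": "."},
]

page_html = render_with_citations(sample_blocks)
```

A title tooltip needs no JavaScript, but it generally doesn't appear on touch screens, so a production interface would likely use a clickable popover instead.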

Citations with Plain Text

Citations aren't limited to PDF documents; you can also use them with plain text sources. Change the source type and media type, and pass the text directly:

python
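article_text = "..."  # Placeholder: the full text of your article

document_block = {
    "type": "document",
    "source": {
        "type": "text",
        "media_type": "text/plain",
        "data": article_text,  # Plain string, no base64 encoding needed
    },
    "title": "earth_article",
    "citations": {"enabled": True},
}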

With plain text sources, citations report character positions (start_char_index and end_char_index) instead of page numbers, pinpointing where in the text Claude found each piece of information.
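
Because character positions map directly onto your original string, you can slice the source to check a citation or show its surroundings. The sketch below assumes zero-based start_char_index and exclusive end_char_index fields; the sample text, the sample citation, and both helper functions are hypothetical.

```python
# Invented source text and citation, for illustration only
article_text = "Earth formed long ago. Volcanoes released gases. Oceans followed."
citation = {
    "type": "char_location",
    "cited_text": "Volcanoes released gases.",
    "document_index": 0,
    "document_title": "earth_article",
    "start_char_index": 23,  # Assumption: zero-based
    "end_char_index": 48,  # Assumption: exclusive, like a Python slice
}


def matches_source(source: str, cite: dict) -> bool:
    """Hypothetical helper: check the cited span against the original text."""
    span = source[cite["start_char_index"]:cite["end_char_index"]]
    # Ignore surrounding whitespace when comparing
    return span.strip() == cite["cited_text"].strip()


def excerpt(source: str, cite: dict, window: int = 10) -> str:
    """Hypothetical helper: bracket the cited span and include nearby text."""
    start, end = cite["start_char_index"], cite["end_char_index"]
    # Clamp at zero so a negative index does not wrap to the end of the string
    before = source[max(0, start - window):start]
    after = source[end:end + window]
    return f"{before}[[{source[start:end]}]]{after}"


print(matches_source(article_text, citation))  # True
print(excerpt(article_text, citation))
# long ago. [[Volcanoes released gases.]] Oceans fo
```

Keep the exact string you sent in the request: if you trim or reformat it afterwards, the positions will no longer line up.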

When to Use Citations

Citations are particularly valuable when:

  • Users need to verify information for accuracy
  • You're working with authoritative documents that users should be able to reference
  • Transparency about information sources is critical for your application
  • Users might want to explore the broader context around specific facts

By implementing citations, you turn Claude from a "black box" that provides answers into a transparent research assistant that shows its work. This builds trust and lets users dig deeper into your source materials when they need to.