Claude Code isn't just a tool for writing code; it's designed to work alongside you through every phase of a software project. Think of it as another engineer on your team who can handle everything from initial setup to deployment and support.

The /init Command
When you start working with Claude Code on a project, run the /init command first. It tells Claude to scan your codebase and learn your project's structure, dependencies, coding style, and architecture.
Claude summarizes what it learns in a file called CLAUDE.md. This file is automatically included as context in future conversations on the project, so Claude has the important details without you repeating them.
You can have multiple CLAUDE.md files for different scopes:
- Project - Shared between all engineers working on the project
- Local - Your personal notes that aren't checked into git
- User - Used across all your projects
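
The three scopes above differ mainly in where each file lives. This minimal Python sketch reports which scopes have a file on disk. The locations (CLAUDE.md in the project root, CLAUDE.local.md beside it, and .claude/CLAUDE.md in your home directory) are assumptions to check against the current Claude Code documentation, and both function names are hypothetical.

```python
from pathlib import Path


def claude_md_paths(project_dir: Path, home_dir: Path) -> dict[str, Path]:
    """Hypothetical helper: map each scope to its assumed file location."""
    # Assumption: these locations may differ in your Claude Code version.
    return {
        "project": project_dir / "CLAUDE.md",        # shared with the team
        "local": project_dir / "CLAUDE.local.md",    # kept out of git
        "user": home_dir / ".claude" / "CLAUDE.md",  # used across projects
    }


def existing_scopes(project_dir: Path, home_dir: Path) -> list[str]:
    """Hypothetical helper: list the scopes whose file exists on disk."""
    paths = claude_md_paths(project_dir, home_dir)
    return [scope for scope, path in paths.items() if path.is_file()]


if __name__ == "__main__":
    print(existing_scopes(Path.cwd(), Path.home()))
```

Under these assumptions the local file sits inside the repository, so listing it in .gitignore keeps it from being committed.
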
When you run /init, you can add directions about the areas you want Claude to focus on. The generated file will include build commands, coding guidelines, and project-specific patterns that Claude should follow.

To add a note later, ask Claude to put it in your CLAUDE.md file. For example: Add "Always use descriptive variable names" to CLAUDE.md. You can also run /memory to open the file yourself.
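
Because CLAUDE.md is a plain Markdown file, adding a note amounts to an ordinary text edit. This sketch shows one way such an edit could look, assuming notes are stored as one bullet per line. The add_note function is hypothetical and is not how Claude itself edits the file.

```python
from pathlib import Path


def add_note(path: Path, note: str) -> bool:
    """Hypothetical helper: append a note as a bullet; return True if added."""
    text = path.read_text(encoding="utf-8") if path.exists() else ""
    bullet = f"- {note}"  # Assumption: one Markdown bullet per note.

    # Skip the write if the same bullet is already in the file.
    if bullet in text.splitlines():
        return False

    # Make sure the new bullet starts on its own line.
    if text and not text.endswith("\n"):
        text += "\n"
    path.write_text(text + bullet + "\n", encoding="utf-8")
    return True
```

Calling add_note(Path("CLAUDE.md"), "Always use descriptive variable names") twice adds the bullet only once, which keeps duplicate lines out of the context.
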
Common Workflows
Claude works best when you treat it as an effort multiplier: the more context and structure you provide, the better the results. Here's an effective three-step workflow:

Step 1: Feed Context into Claude
Before asking Claude to build something, identify files in your codebase that are relevant to the feature you want to create. Ask Claude to read and analyze these files first. This gives Claude examples of your coding patterns and existing functionality it can build upon.
Step 2: Tell Claude to Plan a Solution
Instead of jumping straight to implementation, ask Claude to think through the problem and create a plan. Tell Claude explicitly not to write any code yet and to focus only on the approach and the steps needed.
Step 3: Ask Claude to Implement the Solution
Once you have a solid plan, ask Claude to implement it. Claude will write code based on the context and planning work you've already done together.
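
The three steps above can be sketched as a reusable prompt template. The workflow_prompts function, the prompt wording, and the sample file and feature names are all hypothetical; the point is the order of the prompts and the explicit "no code yet" instruction in the second one.

```python
def workflow_prompts(files: list[str], feature: str) -> list[str]:
    """Hypothetical helper: build the context, plan, and implement prompts."""
    if not files:
        raise ValueError("Step 1 needs at least one file for context")
    # Assumption: the wording is illustrative, not a required format.
    return [
        f"Read {', '.join(files)} and note the patterns they use.",
        f"Plan how to implement {feature}. Do not write any code yet.",
        "Implement the plan.",
    ]


# Hypothetical file names and feature, for illustration only.
prompts = workflow_prompts(["auth.py", "users.py"], "a password reset endpoint")
for number, prompt in enumerate(prompts, start=1):
    print(f"Step {number}: {prompt}")
```

Sending the prompts one at a time gives you a chance to review and adjust the plan before any files change.
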
Test-Driven Development Workflow
For even better results, you can use a test-driven approach:

- Feed context into Claude - Same as before, show Claude relevant files
- Ask Claude to think of test cases - Have Claude brainstorm what tests would validate your new feature
- Ask Claude to implement those tests - Select the most relevant tests and have Claude write them
- Ask Claude to write code that passes the tests - Claude will iterate on the implementation until all tests pass
This approach often produces more robust code because Claude has clear success criteria to work toward.
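
As a small illustration, here is roughly what the last two steps might produce for a hypothetical slugify function that turns a title into a URL-friendly string. The function, its rules, and the test names are assumptions made up for this sketch. The tests come first and define what "done" means.

```python
import re


# Tests written first. The expected values are assumed requirements.
def test_lowercases_and_joins_words():
    assert slugify("Hello World") == "hello-world"


def test_collapses_punctuation():
    assert slugify("C++ & Python!") == "c-python"


def test_blank_title_gives_empty_slug():
    assert slugify("   ") == ""


# Hypothetical implementation, written afterward to make the tests pass.
def slugify(title: str) -> str:
    """Replace each run of characters other than a-z and 0-9 with one hyphen."""
    return re.sub(r"[^a-z0-9]+", "-", title.lower()).strip("-")


# Run every test; a failing assertion stops the script with an error.
for test in (
    test_lowercases_and_joins_words,
    test_collapses_punctuation,
    test_blank_title_gives_empty_slug,
):
    test()
print("all tests pass")
```
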
Practical Example
Here's how the context, plan, and implement steps look in practice. Let's say you want to add a document conversion tool to an existing project:

// First, ask Claude to read relevant files
> Read the math.py and document.py files

// Then ask for planning (not implementation)
> Plan to implement document_path_to_markdown tool:
1. Create a function that:
   - Takes a file path parameter
   - Validates the file exists
   - Determines file type from extension
   - Reads binary data from file
   - Leverages existing binary_document_to_markdown function
   - Returns markdown string
2. Add appropriate documentation
3. Register the tool with MCP server
4. Add tests

// Finally, ask for implementation
> Implement the plan

Claude will then create the function, update the necessary files, write tests, and even run the test suite to verify everything works correctly.
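
For a sense of the result, here is a minimal sketch of the function described in item 1 of the plan. The file_path parameter name, the (binary_data, file_type) signature of binary_document_to_markdown, and the stand-in body that makes the sketch runnable are assumptions; the real project would import its own converter. MCP registration and tests are left out because they depend on the project's setup.

```python
from pathlib import Path


def binary_document_to_markdown(binary_data: bytes, file_type: str) -> str:
    """Hypothetical stand-in for the project's existing converter."""
    # Assumption: the signature is a guess and the output is a placeholder.
    return f"# {file_type} document\n\n{len(binary_data)} bytes"


def document_path_to_markdown(file_path: str) -> str:
    """Convert the document at file_path to a markdown string."""
    path = Path(file_path)

    # Validate that the file exists.
    if not path.is_file():
        raise FileNotFoundError(f"No such file: {file_path}")

    # Determine the file type from the extension, e.g. "Report.PDF" gives "pdf".
    file_type = path.suffix.lower().lstrip(".")
    if not file_type:
        raise ValueError(f"Cannot determine file type: {file_path}")

    # Read the raw bytes and delegate the conversion.
    return binary_document_to_markdown(path.read_bytes(), file_type)
```

The new function handles only the path, so the conversion logic stays in the existing function that Claude read in the first step.
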
Additional Commands
Claude Code includes several helpful commands:
- /clear - Clears conversation history and resets context
- /init - Scans codebase and creates CLAUDE.md documentation
- /memory - Opens your CLAUDE.md files for editing
Claude can also handle routine development tasks like staging and committing changes to git, running tests, and managing dependencies. Instead of switching between your editor and terminal, you can ask Claude to handle these tasks while you focus on the bigger picture.
The key to success with Claude Code is remembering that it's designed to be a collaborative partner, not just a code generator. The more context and structure you provide, the more effectively Claude can help you build and maintain your projects.