Claude Code is a coding assistant that runs directly in your command line. Think of it as having Claude in your terminal, ready to help with whatever coding task you're working on.

What Claude Code Can Do
Claude Code comes with a comprehensive set of tools to help with your development workflow:
- File operations - Search, read, and edit files in your project
- Terminal access - Run commands directly from the conversation
- Web access - Search documentation, fetch code examples, and more
- MCP server support - Add more tools by connecting Model Context Protocol (MCP) servers
The MCP integration is particularly powerful because it lets you extend Claude Code with specialized tools for databases, APIs, or any other service you work with.
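
To give a rough idea of what connecting a server involves, here is a minimal sketch that writes a project-level MCP configuration. It assumes Claude Code reads a file named .mcp.json with a top-level mcpServers key, so check the current documentation before relying on that layout. The write_mcp_config helper, the server name my-database, the my-db-mcp-server command and its flag, and the DB_URL value are all hypothetical placeholders, not a real server.

```shell
#!/bin/sh
# Hypothetical helper: writes an MCP config into the directory given as $1.
write_mcp_config() {
  # Assumption: project-level MCP servers are declared in .mcp.json.
  target="$1/.mcp.json"

  # Refuse to overwrite a config that already exists.
  if [ -e "$target" ]; then
    echo "$target already exists; edit it by hand instead" >&2
    return 1
  fi

  # The server name, command, flag, and env value below are placeholders.
  cat > "$target" <<'EOF'
{
  "mcpServers": {
    "my-database": {
      "command": "my-db-mcp-server",
      "args": ["--read-only"],
      "env": { "DB_URL": "postgres://localhost/example" }
    }
  }
}
EOF
}

# Use PROJECT_DIR if it is set; otherwise try things out in a scratch directory.
project_dir="${PROJECT_DIR:-$(mktemp -d)}"
write_mcp_config "$project_dir" && cat "$project_dir/.mcp.json"
```

Each entry names a server and the command that launches it. To adapt the sketch, swap in the command for a server you actually use and set PROJECT_DIR to your project's root.
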
Claude Code works across macOS, Windows (natively or inside WSL), and Linux, so you can use it regardless of your development environment.

Installation
Getting Claude Code set up takes just two steps:
- Install Claude Code by following Step 1 of the Claude Code quickstart
- Start Claude Code and log in by running claude in your terminal
When you run the claude command for the first time, it will prompt you to log in to your Anthropic account. The full setup guide is available at docs.anthropic.com if you need more detailed instructions.
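
Before logging in, it can help to confirm that the install worked. This is a minimal sketch, assuming a POSIX shell (macOS, Linux, or WSL) and that the installer put claude on your PATH. The check_installed helper is a hypothetical name used for illustration, and the --version flag is assumed to print the installed version.

```shell
#!/bin/sh
# Hypothetical helper: reports whether the command named in $1 can be found.
check_installed() {
  if command -v "$1" >/dev/null 2>&1; then
    echo "$1: found"
  else
    echo "$1: not found"
    return 1
  fi
}

if check_installed claude; then
  # Assumption: --version prints the installed version and exits.
  claude --version
  echo "Run 'claude' from your project directory to start and log in."
else
  echo "Finish the install step, then open a new terminal and try again."
fi
```

If the command isn't found right after installing, opening a new terminal is worth trying first, since a shell that was already running may not have picked up the updated PATH.
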
Once you're logged in, Claude is ready to help with your project directly from the terminal.
You can also use Claude Code without a terminal. The Claude desktop app includes it in its Code tab, on a Pro, Max, Ultra, Team, or Enterprise plan. Later lessons in this course use the claude command, so install it in your terminal to follow along.