When evaluating AI models that generate code, checking whether the response makes sense is not enough. You also need to verify that the generated code has valid syntax and follows the requested format. This is where code-based grading comes in.

How Code Grading Works

Evaluating AI-generated code involves three criteria, split between a code grader and a model grader:

  • Format - The response should return only the requested code type (Python, JSON, or Regex) without explanations
  • Valid Syntax - The generated code should actually parse correctly as the intended language
  • Task Following - The response should directly address what was asked and be accurate

The code grader handles the first two criteria, while the model grader evaluates task following. Together, they check both that the output is usable as code and that it solves the task.

Syntax Validation Functions

To check whether generated code has valid syntax, you can create three helper functions: one parses the output as JSON, one parses it into a Python abstract syntax tree, and one compiles it as a regex:

python
import ast
import json
import re

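def validate_json(text):
    # json.loads raises JSONDecodeError if the text is not valid JSON
    try:
        json.loads(text.strip())
        return 10
    except json.JSONDecodeError:
        return 0

def validate_python(text):
    # ast.parse checks syntax only; it does not execute the code
    try:
        ast.parse(text.strip())
        return 10
    except SyntaxError:
        return 0

def validate_regex(text):
    # re.compile raises re.error if the pattern is malformed
    try:
        re.compile(text.strip())
        return 10
    except re.error:
        return 0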

Each function tries to parse the text in its respective format. If parsing succeeds, the function returns a perfect score of 10. If parsing raises an error, the syntax is invalid and the function returns 0.
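
It helps to see what these checks accept and reject. The minimal sketch below runs the same three parsers on a few made-up outputs. The `score` helper and the sample strings are hypothetical, introduced only to keep the example short.

```python
import ast
import json
import re


def score(parser, error_type, text):
    """Hypothetical helper: return 10 if parser accepts text, else 0."""
    try:
        parser(text.strip())
        return 10
    except error_type:
        return 0


# Bare JSON parses, but a leading sentence makes it invalid.
clean_json = score(json.loads, json.JSONDecodeError, '{"name": "alice"}')
chatty_json = score(json.loads, json.JSONDecodeError, 'Here you go: {"name": "alice"}')

# A missing colon is a syntax error; an undefined name is not.
broken_python = score(ast.parse, SyntaxError, "def f(x)\n    return x + 1")
undefined_name = score(ast.parse, SyntaxError, "print(undefined_name)")

# An unclosed bracket fails, but plain prose is a legal pattern.
broken_regex = score(re.compile, re.error, "[a-z")
prose_regex = score(re.compile, re.error, "Here is your regex")

print(clean_json, chatty_json)        # 10 0
print(broken_python, undefined_name)  # 0 10
print(broken_regex, prose_regex)      # 0 10
```

A score of 10 means only that the text parses. Code that fails at runtime, or a sentence that happens to compile as a regex, still passes, which is why the model grader is needed as well.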

Dataset Format Requirements

For the code grader to know which validator to use, your test cases need to specify the expected output format:

json
{
    "task": "Create a Python function to validate an AWS IAM username",
    "format": "python"
}

You can update your dataset generation prompt to automatically include this format field by adding it to the example output structure.
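
As a rough sketch of that change, the prompt below includes the `format` field in its example structure, and a small loader rejects generated cases that omit it. The prompt wording, `DATASET_PROMPT`, `ALLOWED_FORMATS`, and `load_test_cases` are assumptions for illustration.

```python
import json

# Assumed set of format names, one per validator.
ALLOWED_FORMATS = {"python", "json", "regex"}

# Hypothetical generation prompt; the example structure includes "format".
DATASET_PROMPT = """Generate test cases as a JSON array, for example:
[
    {
        "task": "Description of the task",
        "format": "python"
    }
]
The "format" value must be one of: python, json, regex."""


def load_test_cases(raw):
    """Hypothetical helper: parse a generated dataset and check each format."""
    cases = json.loads(raw)
    for index, case in enumerate(cases):
        if case.get("format") not in ALLOWED_FORMATS:
            raise ValueError(f"test case {index} has a missing or unknown format")
    return cases


sample = (
    '[{"task": "Create a Python function to validate an AWS IAM username",'
    ' "format": "python"}]'
)
cases = load_test_cases(sample)
print(cases[0]["format"])  # python
```

Checking the field when the dataset is loaded surfaces a bad test case before you spend any model calls on it.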

Improving Prompt Clarity

To get better results from your AI model, make your prompt instructions more specific about the expected output format:

* Respond only with Python, JSON, or a plain Regex
* Do not add any comments or commentary or explanation

You can also pre-fill the assistant message with the opening of a code block and stop generation at the closing backticks, which encourages the model to return just the raw code:

python
add_assistant_message(messages, "```code")
output = chat(messages, stop_sequences=["```"])

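The pre-filled text prompts Claude to start writing code immediately, and the generic "code" label means you don't have to specify Python, JSON, or Regex ahead of time. The stop sequence ends the response when the code block closes, so no trailing explanation is included.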
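
The sketch below shows how the format instructions, the pre-filled message, and the stop sequence fit together, without calling a model. `build_messages` and `truncate_at_stop` are hypothetical helpers, the task text and model continuation are made up, and the truncation only simulates what a stop sequence does during generation.

```python
FENCE = "`" * 3  # three backticks


def build_messages(task):
    """Hypothetical helper: user prompt plus a pre-filled assistant turn."""
    prompt = (
        f"{task}\n\n"
        "* Respond only with Python, JSON, or a plain Regex\n"
        "* Do not add any comments or commentary or explanation"
    )
    return [
        {"role": "user", "content": prompt},
        # The model continues from inside this opened code block.
        {"role": "assistant", "content": FENCE + "code"},
    ]


def truncate_at_stop(text, stop):
    """Hypothetical helper: keep only the text before the first stop string."""
    return text.split(stop, 1)[0]


messages = build_messages("Create a JSON object with ok set to true")

# Made-up continuation: code, closing backticks, then unwanted commentary.
continuation = '\n{"ok": true}\n' + FENCE + "\nThis object sets ok to true."
output = truncate_at_stop(continuation, FENCE)
print(output.strip())  # {"ok": true}
```

The remaining text still has surrounding newlines, which the validators remove by calling `strip()` before parsing.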

Combining Scores

First, pick the validator that matches each test case:

python
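def grade_syntax(output, test_case):
    # Route the output to the validator named by the test case's format field
    if test_case["format"] == "json":
        return validate_json(output)
    if test_case["format"] == "python":
        return validate_python(output)
    # Any other format value is treated as a regex
    return validate_regex(output)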
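
Because this function falls back to the regex validator, a mistyped format such as "pyhton" would be graded as a regex without any warning. One possible stricter variant, sketched below, uses a lookup table and raises on unknown formats. `PARSERS` and `grade_syntax_strict` are hypothetical names for illustration.

```python
import ast
import json
import re

# Hypothetical table: format name -> (parser, exception raised on bad syntax).
PARSERS = {
    "json": (json.loads, json.JSONDecodeError),
    "python": (ast.parse, SyntaxError),
    "regex": (re.compile, re.error),
}


def grade_syntax_strict(output, test_case):
    """Hypothetical variant of grade_syntax that rejects unknown formats."""
    format_name = test_case["format"]
    if format_name not in PARSERS:
        raise ValueError(f"unknown format: {format_name!r}")
    parser, error_type = PARSERS[format_name]
    try:
        parser(output.strip())
        return 10
    except error_type:
        return 0


print(grade_syntax_strict("x = 1", {"format": "python"}))  # 10
print(grade_syntax_strict("x = 1", {"format": "json"}))    # 0
```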

The final step is merging the model grader score with the code grader score. A simple approach is to take the average inside run_test_case:

python
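# Task following, judged by the model grader
model_grade = grade_by_model(test_case, output)
model_score = model_grade["score"]
# Format and syntax, judged by the code grader (0 or 10)
syntax_score = grade_syntax(output, test_case)

# Equal-weight average of the two scores
score = (model_score + syntax_score) / 2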

This gives equal weight to content quality and syntactic correctness. You can adjust the weights based on which matters more for your use case.
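
A weighted average is one way to make that trade-off adjustable. In this sketch, `combine_scores` and `model_weight` are hypothetical names, the input scores are made up, and both scores are assumed to top out at 10.

```python
def combine_scores(model_score, syntax_score, model_weight=0.5):
    """Hypothetical helper: weighted average of the two grader scores.

    Assumes both scores share the same scale (maximum of 10).
    """
    if not 0 <= model_weight <= 1:
        raise ValueError("model_weight must be between 0 and 1")
    return model_weight * model_score + (1 - model_weight) * syntax_score


# The default weight reproduces the simple average.
print(combine_scores(8, 10))                     # 9.0
# Favoring the model grader pulls the result toward its score.
print(combine_scores(8, 10, model_weight=0.75))  # 8.5
# With equal weights, invalid syntax halves the model score.
print(combine_scores(9, 0))                      # 4.5
```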

Testing Your Implementation

Once you've implemented code grading, run your evaluation to get a baseline score. The number isn't inherently good or bad; what matters is whether you can raise it by refining your prompts. This gives you a quantitative way to measure prompt engineering progress instead of relying on subjective assessment.
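
As a minimal sketch of that comparison, you could average the per-test scores for each prompt version and look at the difference. This assumes each result is a dictionary with a "score" key; `average_score` is a hypothetical helper and the numbers are placeholders, not real evaluation results.

```python
from statistics import mean


def average_score(results):
    """Hypothetical helper: mean of the combined score across test cases."""
    return mean(result["score"] for result in results)


# Placeholder scores for the same three test cases under two prompt versions.
baseline_results = [{"score": 9.0}, {"score": 4.5}, {"score": 7.5}]
revised_results = [{"score": 9.0}, {"score": 8.5}, {"score": 8.0}]

baseline = average_score(baseline_results)
revised = average_score(revised_results)
print(baseline, revised, revised - baseline)  # 7.0 8.5 1.5
```

Keep the dataset fixed between runs so that a change in the average reflects the prompt rather than the test cases.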