Code execution and the Files API

Lesson 46 · 10 min

The Anthropic API offers two features that work especially well together: the Files API and Code Execution. They might seem unrelated at first, but combining them lets you hand Claude a file, have it write and run code against that file, and download whatever it produces.

Files API

The Files API is an alternative way to get files to Claude. Instead of encoding images or PDFs as base64 data directly in your messages, you upload them ahead of time and reference them later by ID.

[Figure: Our server sends Claude raw image data and the text "What do you see in this image?", and Claude replies "I see a tall tree".]
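
For comparison, here is a minimal sketch of the inline approach, where the image bytes travel inside the message itself. The helper name inline_image_message and the placeholder bytes are hypothetical, and the block layout assumes the Messages API's base64 image source format.

```python
import base64


def inline_image_message(image_bytes, media_type, question):
    """Hypothetical helper: build a user message carrying the image as base64."""
    # JSON cannot hold raw bytes, so the image is encoded as ASCII text.
    encoded = base64.standard_b64encode(image_bytes).decode("ascii")
    return {
        "role": "user",
        "content": [
            {
                # Assumed layout for a base64 image source.
                "type": "image",
                "source": {"type": "base64", "media_type": media_type, "data": encoded},
            },
            {"type": "text", "text": question},
        ],
    }


# Placeholder bytes stand in for a real PNG file.
message = inline_image_message(
    b"fake-png-bytes", "image/png", "What do you see in this image?"
)
```

Every request that needs this image has to resend the full encoded payload.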

Here's how the Files API works:

  • Upload your file (image, PDF, text, etc.) with a separate API call
  • Receive a file metadata object containing a unique file ID
  • Reference that file ID in future messages instead of including raw file data

[Figure: Our server sends the file ID in an image block plus "What do you see in this image?", and Claude replies "I see a tall tree".]
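
A message that references an uploaded image might look like the sketch below. The helper name file_image_message and the ID "file_example123" are hypothetical, and the "file" source layout is an assumption to check against the current Files API documentation.

```python
def file_image_message(file_id, question):
    """Hypothetical helper: build a user message that points at an uploaded image."""
    return {
        "role": "user",
        "content": [
            # Assumed layout: the source holds only the ID, not the image data.
            {"type": "image", "source": {"type": "file", "file_id": file_id}},
            {"type": "text", "text": question},
        ],
    }


# "file_example123" is a made-up ID; a real one comes from the upload response.
first = file_image_message("file_example123", "What do you see in this image?")
second = file_image_message("file_example123", "What season does it look like?")
```

Both messages reuse the same upload, so only the short ID is sent each time.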

This approach is particularly useful when you reference the same file many times, or when a file is large enough that resending it in every request would be wasteful.
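
A rough back-of-the-envelope sketch shows the difference. Base64 turns every 3 bytes into 4 characters, so inline data grows by about a third and is resent each time. The 3 MB file and the 10 requests are sample values for illustration, and the file ID itself and JSON and HTTP overhead are ignored.

```python
def base64_size(num_bytes):
    """Characters needed to base64-encode num_bytes, including padding."""
    return 4 * ((num_bytes + 2) // 3)


def bytes_sent_inline(file_size, requests):
    # The encoded file is included in every request.
    return requests * base64_size(file_size)


def bytes_sent_with_files_api(file_size):
    # One upload, then only the ID per request (not counted here).
    return file_size


inline_total = bytes_sent_inline(3_000_000, 10)
files_total = bytes_sent_with_files_api(3_000_000)
print(inline_total)  # 40000000
print(files_total)   # 3000000
```

The savings are in bytes sent over the wire. Claude still has to read the file's content in each request that references it.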

Code Execution Tool

Code execution is a server-side tool, so you don't have to implement it yourself. You include a predefined tool schema in your request, and Claude can choose to run Python code in an isolated Docker container.
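
A minimal sketch of such a request follows. The tool type and name match the ones this lesson uses; the function name, the "your-model-id" placeholder, and the 4096 token limit are hypothetical.

```python
def code_execution_request(model, prompt, max_tokens=4096):
    """Hypothetical helper: build request parameters that enable code execution."""
    return {
        "model": model,
        "max_tokens": max_tokens,  # assumed limit, adjust as needed
        "messages": [{"role": "user", "content": prompt}],
        # Only a type and a name: no input schema and no handler on our side.
        "tools": [{"type": "code_execution_20250825", "name": "code_execution"}],
    }


# "your-model-id" is a placeholder for a model that supports the tool.
request = code_execution_request(
    "your-model-id", "What is pi to the 50th decimal place?"
)
```

Unlike a custom tool, there is no function of yours to call and no tool result to send back, because the code runs on Anthropic's side.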

[Figure: Our server asks Claude for pi to the 50th decimal place; Claude returns code, the result "3.1415926535", and a text answer.]
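
To give a feel for what might run inside the container, here is one way to compute those digits. This is an illustrative sketch using Machin's formula, pi = 4 * (4 * arctan(1/5) - arctan(1/239)), not necessarily the code Claude would write; the function names and the 10 guard digits are assumptions.

```python
def arctan_inverse(x, scale):
    """Approximate arctan(1/x) * scale with its Taylor series in integer math."""
    total = 0
    power = scale // x  # holds scale / x**(2k + 1) for the current term k
    divisor = 1
    sign = 1
    while power:
        total += sign * (power // divisor)
        power //= x * x
        divisor += 2
        sign = -sign
    return total


def pi_digits(places):
    """Return pi truncated to the given number of decimal places."""
    guard = 10  # assumed number of extra digits to absorb truncation error
    scale = 10 ** (places + guard)
    pi_scaled = 4 * (4 * arctan_inverse(5, scale) - arctan_inverse(239, scale))
    digits = str(pi_scaled // 10 ** guard)
    return f"{digits[0]}.{digits[1:]}"


print(pi_digits(50))  # 3.14159265358979323846264338327950288419716939937510
```

Running code like this gives Claude computed digits to report instead of digits recalled from memory.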

Key characteristics of the code execution environment:

  • Runs in an isolated Docker container
  • No network access (can't make external API calls)
  • Claude can execute code multiple times during a single conversation
  • Results are captured and interpreted by Claude for the final response

Combining Files API and Code Execution

The two features complement each other. Because the Docker container has no network access, code running inside it can't fetch your data or send results anywhere, so the Files API becomes the primary way to move data in and out of the execution environment.

[Figure: A user message with a container upload block and text, followed by Claude's reply of code, results, and text.]

Here's a typical workflow:

  1. Upload your data file (like a CSV) using the Files API
  2. Include a container upload block in your message with the file ID
  3. Ask Claude to analyze the data
  4. Claude writes and executes code to process your file
  5. Claude can generate outputs (like plots) that you can download

Practical Example

Let's work through an example using streaming service data. The CSV file has one row per user, including subscription tier, viewing habits, and whether the user has churned (canceled their subscription).

[Figure: streaming.csv, with columns such as UserID, SubscriptionTier, and TotalViewingHoursLastMonth, and rows starting from USER_00001.]
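
A churn analysis usually starts by comparing churn rates across groups, which the sketch below does for a file shaped like this one. SubscriptionTier comes from the file above; the churn column name and the value that marks a churned user are passed in as arguments, and churn_rate_by is a hypothetical helper.

```python
import csv
from collections import defaultdict


def churn_rate_by(lines, group_column, churn_column, churned_value):
    """Hypothetical helper: fraction of churned users for each group value."""
    totals = defaultdict(int)
    churned = defaultdict(int)
    for row in csv.DictReader(lines):
        group = row[group_column]
        totals[group] += 1
        # churned_value is whatever the file uses to mark a churned user.
        if row[churn_column] == churned_value:
            churned[group] += 1
    return {group: churned[group] / count for group, count in totals.items()}
```

Passing an open streaming.csv handle, "SubscriptionTier", and the file's churn column name and churned value would give a per-tier baseline to compare against Claude's findings.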

First, upload the file using a helper function that wraps the Files API:

python
# upload() is a helper; the returned metadata holds the file ID in .id
file_metadata = upload("streaming.csv")
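
The lesson doesn't show the body of upload, so here is a minimal sketch of what it could look like. The Anthropic Python SDK exposes the Files API as client.files.upload, and the sketch takes the client as an explicit argument, whereas the lesson's call passes only the file name.

```python
import mimetypes
from pathlib import Path


def upload(file_path, client):
    """Hypothetical version of the helper; client is an anthropic.Anthropic instance."""
    path = Path(file_path)
    # Guess the MIME type from the extension, with a generic binary fallback.
    mime_type = mimetypes.guess_type(path.name)[0] or "application/octet-stream"
    with path.open("rb") as handle:
        # The file argument accepts a (name, file object, MIME type) tuple.
        return client.files.upload(file=(path.name, handle, mime_type))
```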

Then create a message that includes both the uploaded file and a request for analysis:

python
messages = []
add_user_message(
    messages,
    [
        {
            "type": "text",
            "text": (
                "Run a detailed analysis to determine major drivers of churn. "
                "Your final output should include at least one detailed plot "
                "summarizing your findings."
            ),
        },
        # Makes the uploaded CSV available inside the execution container
        {"type": "container_upload", "file_id": file_metadata.id},
    ],
)

# Keep the response so its content blocks can be inspected afterward
response = chat(
    messages,
    tools=[{"type": "code_execution_20250825", "name": "code_execution"}],
)
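
The add_user_message and chat helpers aren't defined in this lesson, so the sketch below shows one plausible version. The explicit client and model arguments and the token limit are choices made for this sketch.

```python
def add_user_message(messages, content):
    """Hypothetical helper: append a user turn (a string or a list of blocks)."""
    messages.append({"role": "user", "content": content})


def chat(messages, client, model, tools=None, max_tokens=4096):
    """Hypothetical helper: send the conversation and return the response."""
    params = {
        "model": model,
        "max_tokens": max_tokens,
        "messages": messages,
    }
    if tools:
        # Only include the tools field when there is something to offer.
        params["tools"] = tools
    return client.messages.create(**params)
```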

Understanding the Response

When Claude uses code execution, the response contains multiple types of blocks:

  • Text blocks - Claude's analysis and explanations
  • Server tool use blocks - The actual code Claude decided to run
  • Code execution tool result blocks - Output from running the code

[Figure: Printed response showing a text block about churn drivers, a server tool use block whose code imports pandas, and then a tool result.]
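
One way to read such a response is to branch on each block's type, as in this sketch. It assumes the blocks have been converted to plain dictionaries, that result block types end in "code_execution_tool_result", and that shell results carry a stdout field; describe_block is a hypothetical name.

```python
def describe_block(block):
    """Hypothetical helper: summarize one response content block as a string."""
    kind = block["type"]
    if kind == "text":
        return f"Claude: {block['text']}"
    if kind == "server_tool_use":
        # The input holds whatever Claude asked the tool to run.
        return f"Ran {block['name']}: {block['input']}"
    if kind.endswith("code_execution_tool_result"):
        result = block["content"]
        # Assumption: stdout is present for shell runs; otherwise show the raw result.
        return f"Output: {result.get('stdout', result)}"
    return f"Other block: {kind}"
```

Printing describe_block for each block in order gives a readable log of what Claude said, ran, and got back.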

Claude might execute code multiple times during a single response, iteratively building up its analysis. Each execution cycle includes the code and its results.
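
To reconstruct those cycles, you can match each tool call with its result. This sketch assumes dictionary blocks where a server tool use block has an id and its result block repeats that value as tool_use_id; execution_cycles is a hypothetical name.

```python
def execution_cycles(content):
    """Hypothetical helper: return (tool input, result) pairs in call order."""
    # Assumption: result blocks point back to their call through tool_use_id.
    results = {
        block["tool_use_id"]: block["content"]
        for block in content
        if "tool_use_id" in block
    }
    return [
        # A call with no matching result is paired with None.
        (block["input"], results.get(block["id"]))
        for block in content
        if block["type"] == "server_tool_use"
    ]
```

Matching by ID rather than by position keeps the pairs correct even when text blocks appear between a call and its result.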

Downloading Generated Files

Claude can also generate files (like plots or reports) and make them available for download. When Claude creates a visualization, the file is saved in the container, and you can download it using the Files API.

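Look for blocks with type: "bash_code_execution_output" in the response, nested inside the tool result blocks. Each one contains the file ID of a generated file, which you pass to a download helper:

python
# download_file() is a helper; replace the string with an ID from the response
download_file("file_id_from_response")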
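
A minimal sketch of collecting those IDs and saving the files follows. Output entries sit in a content list inside the result of a "bash_code_execution_tool_result" block, and the SDK provides client.files.retrieve_metadata and client.files.download. The generated_file_ids helper and the client and output_dir arguments are hypothetical.

```python
from pathlib import Path


def generated_file_ids(content):
    """Hypothetical helper: list the IDs of files created during code execution."""
    file_ids = []
    for block in content:
        if block.type != "bash_code_execution_tool_result":
            continue
        # Only a bash_code_execution_result has a content list to read.
        if block.content.type != "bash_code_execution_result":
            continue
        for item in block.content.content:
            if item.type == "bash_code_execution_output":
                file_ids.append(item.file_id)
    return file_ids


def download_file(file_id, client, output_dir="."):
    """Hypothetical version of the helper: save a generated file locally."""
    metadata = client.files.retrieve_metadata(file_id)
    # Keep only the base name so the file lands inside output_dir.
    target = Path(output_dir) / Path(metadata.filename).name
    client.files.download(file_id).write_to_file(target)
    return target
```

Calling download_file for each ID returned by generated_file_ids would save every plot or report that the response returned as a file ID.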

[Figure: Downloaded multi-panel churn analysis plot showing 500 users, a 38.6% churn rate, and customer service interactions as the top churn driver.]

The result is a written analysis plus a multi-panel plot that would have taken significant manual coding to produce.

Beyond Data Analysis

Data analysis is a natural fit, but the Files API and code execution also work well together for other tasks:

  • Image processing and manipulation
  • Document parsing and transformation
  • Mathematical computations and modeling
  • Report generation with custom formatting

The key is that you can delegate complex computational tasks to Claude while controlling the inputs and outputs through the Files API. Claude becomes a coding assistant that not only writes solutions but also runs them and iterates on the results.