Prompts in MCP servers let you define pre-built, high-quality instructions that clients can use instead of writing their own from scratch. Think of them as carefully crafted templates that tend to give better results than what users would write on the spot.

Why Use Prompts?

Let's say you want Claude to reformat a document as Markdown. A user could just type "convert report.pdf to markdown" and get a usable result. But they'd probably get a much better one from a thoroughly tested prompt that spells out formatting, structure, and output requirements.

Figure: The user's one-line prompt beside a tested prompt that sets a document conversion role, formatting rules, and analysis tags.

The key insight is that users can accomplish these tasks on their own, but they'll get more consistent, higher-quality results from prompts the MCP server authors have already developed and tested.

How Prompts Work

A prompt defines a set of user and assistant messages that clients can use directly. When a client requests a prompt, your server returns a list of messages that the client can then send to Claude.
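To make that exchange concrete, here's a minimal sketch of the data involved, written as plain dictionaries. It assumes the server answers an MCP prompts/get request with text-only messages; the message text and the to_claude_messages helper are hypothetical, not part of any SDK.

```python
# Hypothetical request a client might send for the "format" prompt.
request = {
    "jsonrpc": "2.0",
    "id": 1,
    "method": "prompts/get",
    "params": {"name": "format", "arguments": {"doc_id": "report.pdf"}},
}

# Hypothetical result: each message has a role and one content block.
result = {
    "description": "Rewrites the contents of the document in Markdown format.",
    "messages": [
        {
            "role": "user",
            "content": {"type": "text", "text": "Reformat report.pdf as Markdown."},
        }
    ],
}


def to_claude_messages(prompt_result: dict) -> list[dict]:
    """Hypothetical helper: flatten text blocks into role/content pairs."""
    messages = []
    for message in prompt_result["messages"]:
        content = message["content"]
        # Assumption: this client only handles text content.
        if content["type"] != "text":
            raise ValueError(f"unsupported content type: {content['type']}")
        messages.append({"role": message["role"], "content": content["text"]})
    return messages


print(to_claude_messages(result))
# [{'role': 'user', 'content': 'Reformat report.pdf as Markdown.'}]
```

The client never writes the instructions itself: it supplies the arguments and forwards the messages that come back.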

Figure: An MCP server containing a prompt named "format", whose format_document function (shown below) returns a list of messages.

The basic structure looks like this:

  • Define prompts using the @mcp.prompt() decorator
  • Add a name and description for each prompt
  • Return a list of messages that form the complete prompt
  • Keep each prompt high quality, well-tested, and relevant to your MCP server's purpose
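One way to picture these steps is a small registry that maps a prompt name to its description and function. The sketch here is a simplified mental model, not how FastMCP is actually implemented; ToyServer, its methods, and the "summarize" prompt are all hypothetical.

```python
class ToyServer:
    """Hypothetical stand-in for an MCP server's prompt registry."""

    def __init__(self):
        # Maps prompt name -> (description, function)
        self._prompts = {}

    def prompt(self, name: str, description: str):
        """Decorator factory that records the function under the given name."""
        def register(fn):
            self._prompts[name] = (description, fn)
            return fn
        return register

    def list_prompts(self) -> list[dict]:
        """Return the name and description a client would browse."""
        return [
            {"name": name, "description": description}
            for name, (description, _) in self._prompts.items()
        ]

    def get_prompt(self, name: str, arguments: dict) -> list[dict]:
        """Call the registered function with the client's arguments."""
        _, fn = self._prompts[name]
        return fn(**arguments)


server = ToyServer()


# Hypothetical prompt used only for illustration.
@server.prompt(name="summarize", description="Summarizes a document.")
def summarize_document(doc_id: str) -> list[dict]:
    return [{"role": "user", "content": f"Summarize the document {doc_id}."}]


print(server.get_prompt("summarize", {"doc_id": "report.pdf"}))
# [{'role': 'user', 'content': 'Summarize the document report.pdf.'}]
```

Notice that the client refers to the prompt by its registered name ("summarize"), not by the Python function name.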

Building a Format Command

Here's how to implement a document formatting prompt. First, import the base message types, along with Pydantic's Field for describing the prompt's arguments:

python
from mcp.server.fastmcp.prompts import base
from pydantic import Field

Then define your prompt function on your server's existing FastMCP instance (named mcp here):

python
# Register the prompt under the name and description clients will see
@mcp.prompt(
    name="format",
    description="Rewrites the contents of the document in Markdown format."
)
def format_document(
    doc_id: str = Field(description="Id of the document to format")
) -> list[base.Message]:
    # Interpolate the client-supplied doc_id into the instructions
    prompt = f"""
Your goal is to reformat a document to be written with markdown syntax.

The id of the document you need to reformat is:

{doc_id}

Add in headers, bullet points, tables, etc. as necessary. Feel free to add in extra formatting.
Use the 'edit_document' tool to edit the document. After the document has been reformatted...
"""

    # Return the instructions as a single user message
    return [
        base.UserMessage(prompt)
    ]
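The function's parameters become the arguments a client fills in. As a rough illustration of that idea, this sketch reads a signature and lists each argument's name, description, and whether it's required. It swaps Pydantic's Field for the standard library's Annotated so it runs on its own; format_stub, its style parameter, and describe_arguments are hypothetical, and FastMCP's own logic differs.

```python
import inspect
from typing import Annotated, get_type_hints


# Hypothetical prompt function; "style" is an invented optional argument.
def format_stub(
    doc_id: Annotated[str, "Id of the document to format"],
    style: Annotated[str, "Markdown flavor to target"] = "commonmark",
) -> str:
    return f"Reformat {doc_id} as {style} Markdown."


def describe_arguments(fn) -> list[dict]:
    """Hypothetical helper: build argument metadata from a signature."""
    hints = get_type_hints(fn, include_extras=True)
    arguments = []
    for name, param in inspect.signature(fn).parameters.items():
        # Annotated stores its extra values in __metadata__.
        metadata = getattr(hints.get(name), "__metadata__", ())
        arguments.append({
            "name": name,
            "description": metadata[0] if metadata else None,
            # A parameter with no default value must be supplied.
            "required": param.default is inspect.Parameter.empty,
        })
    return arguments


for argument in describe_arguments(format_stub):
    print(argument["name"], argument["required"])
# doc_id True
# style False
```

This is why a clear argument description matters: it tells users what value to provide.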

Testing Your Prompts

You can test prompts using the MCP Inspector. Open the Prompts section, select your prompt, and fill in any required arguments. The Inspector then shows the generated messages that would be sent to Claude.

Figure: MCP Inspector showing the "format" prompt with doc_id outlook.pdf and the Get Prompt result, one message with role "user".

This lets you verify that your prompt interpolates variables correctly and produces the expected message structure before using it in a real application.
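You can write the same checks in code so they run on every change. This is a minimal sketch, assuming the messages have already been reduced to role/text dictionaries and that the prompt should produce exactly one user message; check_messages and the sample messages are hypothetical.

```python
def check_messages(messages: list[dict], doc_id: str) -> list[str]:
    """Hypothetical check: return a list of problems (empty means OK)."""
    # Assumption: the "format" prompt returns exactly one user message.
    if len(messages) != 1:
        return [f"expected 1 message, got {len(messages)}"]

    problems = []
    message = messages[0]
    if message["role"] != "user":
        problems.append("first message is not from the user")
    if doc_id not in message["text"]:
        problems.append("doc_id was not interpolated")
    # A literal placeholder usually means the f prefix was left off the string.
    if "{doc_id}" in message["text"]:
        problems.append("raw placeholder left in prompt")
    return problems


good = [{"role": "user", "text": "Reformat this document: outlook.pdf"}]
bad = [{"role": "user", "text": "Reformat this document: {doc_id}"}]

print(check_messages(good, "outlook.pdf"))
# []
print(check_messages(bad, "outlook.pdf"))
# ['doc_id was not interpolated', 'raw placeholder left in prompt']
```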

Best Practices

When creating prompts for your MCP server:

  • Focus on tasks that are central to your server's purpose
  • Write detailed, specific instructions rather than vague requests
  • Test your prompts thoroughly with different inputs
  • Include clear descriptions so users understand what each prompt does
  • Consider how the prompt will work with your server's tools and resources
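Two of these practices, testing with different inputs and keeping prompts in sync with your tools, are easy to automate. Here's one possible approach, assuming your prompts mention tools in the form 'name' tool; build_format_prompt, unknown_tools, the tool set, and the sample ids are hypothetical.

```python
import re

# Assumption: the tool names your server actually registers.
REGISTERED_TOOLS = {"edit_document"}


def build_format_prompt(doc_id: str) -> str:
    """Hypothetical template builder, kept separate so it's easy to test."""
    if not doc_id.strip():
        raise ValueError("doc_id must not be empty")
    return (
        f"Reformat the document {doc_id} with Markdown syntax.\n"
        "Use the 'edit_document' tool to edit the document."
    )


def unknown_tools(prompt: str, tools: set[str]) -> set[str]:
    """Return tool names the prompt mentions that the server doesn't have."""
    # Assumption: tools are referenced as 'name' tool in the prompt text.
    mentioned = set(re.findall(r"'(\w+)' tool", prompt))
    return mentioned - tools


# Try a plain id, one with spaces, and one containing braces.
for sample_id in ["report.pdf", "Q3 notes.txt", "{draft}.md"]:
    text = build_format_prompt(sample_id)
    assert sample_id in text
    assert not unknown_tools(text, REGISTERED_TOOLS)
```

If you later rename edit_document and update the tool set but forget the prompt, the second assertion fails before a user runs into the mismatch.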

Remember that prompts should offer value users couldn't easily get on their own. They should capture your expertise in the domain your MCP server covers.