Resources in MCP servers expose data to clients, much like GET request handlers in a typical HTTP server. Use them when a client needs to fetch information rather than perform an action.

Understanding Resources Through an Example

Let's say you want to build a document mention feature where users can type @document_name to reference files. This requires two operations:

  • Getting a list of all available documents (for autocomplete)
  • Fetching the contents of a specific document (when mentioned)

[Figure: An "@" typed in a chat prompt opens a list of documents, such as deposition.md and spec.md, each labeled "Resource".]

When a user types @, your application shows the available documents. When they submit a message that contains a mention, it fetches that document and injects its contents into the prompt sent to Claude.

[Figure: Typing "@" lists documents such as design.md, each labeled "Resource", and a mention injects the contents of report.pdf.]
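
To make the two operations concrete, here is a minimal sketch of the application side. It reads from an in-memory dictionary instead of an MCP server, and the sample contents, the suggest and build_prompt helpers, and the bracketed prompt format are all assumptions made for illustration.

```python
import re

# Hypothetical in-memory store standing in for the server's documents.
docs = {
    "deposition.md": "Deposition text.",
    "design.md": "Design notes.",
    "report.pdf": "Report text.",
}


def suggest(prefix: str) -> list[str]:
    """Hypothetical helper: names to offer after the user types @ and a prefix."""
    return sorted(name for name in docs if name.startswith(prefix))


def build_prompt(message: str) -> str:
    """Hypothetical helper: prepend the contents of each mentioned document."""
    blocks = []
    for mention in re.findall(r"@(\S+)", message):
        # Drop trailing punctuation, as in "@report.pdf."
        name = mention.rstrip(".,!?;:")
        if name in docs:  # Unknown mentions are ignored
            # Assumed format: a bracketed name followed by the contents
            blocks.append(f"[{name}]\n{docs[name]}")
    return "\n\n".join(blocks + [message])


print(suggest("de"))  # ['deposition.md', 'design.md']
print(build_prompt("Summarize @report.pdf."))
```

In a real client, the two dictionary lookups would be replaced by reads against the MCP server: one for the list of names and one for each mentioned document.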

How Resources Work

Resources follow a request-response pattern. Your client sends a ReadResourceRequest with a URI, and the MCP server responds with the data. The URI acts like an address for the resource you want to access.
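
On the wire, MCP uses JSON-RPC 2.0, and a ReadResourceRequest corresponds to the resources/read method. The sketch below simulates one round trip without a real server. The store dictionary and the read_request and handle helpers are hypothetical; an SDK normally builds and parses these messages for you.

```python
import json

# Hypothetical server-side data: URI -> (MIME type, text payload)
store = {
    "docs://documents": ("application/json", '["deposition.md", "plan.md"]'),
}


def read_request(uri: str, request_id: int) -> str:
    """Hypothetical client helper: encode a resources/read request."""
    return json.dumps({
        "jsonrpc": "2.0",
        "id": request_id,
        "method": "resources/read",
        "params": {"uri": uri},  # The URI is the resource's address
    })


def handle(raw_request: str) -> str:
    """Hypothetical server handler: look up the URI and encode the response."""
    request = json.loads(raw_request)
    uri = request["params"]["uri"]
    mime_type, text = store[uri]
    return json.dumps({
        "jsonrpc": "2.0",
        "id": request["id"],  # Echo the id so the client can pair the reply
        "result": {
            "contents": [{"uri": uri, "mimeType": mime_type, "text": text}]
        },
    })


response = json.loads(handle(read_request("docs://documents", 1)))
print(response["result"]["contents"][0]["mimeType"])  # application/json
```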

[Figure: One MCP server containing two resource definitions, list_docs and fetch_doc, shown in the code below.]

Types of Resources

There are two types of resources:

[Figure: Decorator code for a direct resource, with no parameters in its URI, and a templated resource, with a doc_id parameter.]

  • Direct Resources: Fixed URIs with no parameters, like docs://documents
  • Templated Resources: URIs with parameters, like docs://documents/{doc_id}

For templated resources, the Python SDK automatically parses parameters from the URI and passes them as keyword arguments to your function, so each placeholder name must match an argument name.
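
One way to picture this parsing step is to turn each placeholder into a named regular expression group. This is a simplified sketch of the idea, not the SDK's own code: the match_template helper, the sample docs entry, and the rule that a parameter cannot contain a slash are assumptions.

```python
import re
from typing import Optional

# Hypothetical sample data
docs = {"plan.md": "Project plan."}


def match_template(template: str, uri: str) -> Optional[dict[str, str]]:
    """Hypothetical helper: return the URI's parameters, or None if no match."""
    # Splitting on a capturing group alternates literal text and placeholder names
    parts = re.split(r"\{(\w+)\}", template)
    pattern = "".join(
        # Assumption: a parameter value is a single path segment (no slashes)
        f"(?P<{part}>[^/]+)" if i % 2 else re.escape(part)
        for i, part in enumerate(parts)
    )
    match = re.fullmatch(pattern, uri)
    return match.groupdict() if match else None


def fetch_doc(doc_id: str) -> str:
    return docs[doc_id]


params = match_template("docs://documents/{doc_id}", "docs://documents/plan.md")
print(params)  # {'doc_id': 'plan.md'}
print(fetch_doc(**params))  # Project plan.
```

Because the call is fetch_doc(**params), renaming the placeholder without renaming the argument would break it.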

Implementing Resources

Resources are defined using the @mcp.resource() decorator. Here's how to create both types:

Direct Resource (List Documents)

python
@mcp.resource(
    "docs://documents",
    mime_type="application/json"
)
def list_docs() -> list[str]:
    return list(docs.keys())

Templated Resource (Fetch Document)

```python
@mcp.resource(
    "docs://documents/{doc_id}",
    mime_type="text/plain"
)
def fetch_doc(doc_id: str) -> str:
    # doc_id is filled in from the {doc_id} placeholder in the URI
    if doc_id not in docs:
        raise ValueError(f"Doc with id {doc_id} not found")
    return docs[doc_id]
```

MIME Types

Resources can return any type of data - strings, JSON, binary, etc. The mime_type parameter gives clients a hint about what kind of data you're returning:

  • application/json: Structured JSON data
  • text/plain: Plain text content
  • Any other valid MIME type, for other data formats
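
A client can use this hint to decide how to decode what it receives. In the protocol, each content entry carries either a text field or a base64-encoded blob field for binary data. The decode helper and sample entries below are hypothetical, a minimal sketch that handles only these cases.

```python
import base64
import json
from typing import Any


def decode(content: dict[str, str]) -> Any:
    """Hypothetical helper: turn one content entry into a Python value."""
    if "blob" in content:
        # Binary payloads arrive base64-encoded
        return base64.b64decode(content["blob"])
    if content.get("mimeType") == "application/json":
        return json.loads(content["text"])
    # Assumption: treat any other text payload as a plain string
    return content["text"]


print(decode({"mimeType": "application/json", "text": '["plan.md"]'}))  # ['plan.md']
print(decode({"mimeType": "text/plain", "text": '["plan.md"]'}))  # ["plan.md"]
```

The two calls receive the same text, but only the first returns a list; the MIME type is what tells them apart.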

The MCP Python SDK automatically serializes your return values, so list_docs can return a plain Python list without converting it to a JSON string first.

Testing Resources

You can test your resources using the MCP Inspector. Run your server with:

```bash
uv run mcp dev mcp_server.py
```

Then open the Inspector in your browser and connect to your server. The Resources tab has two sections:

[Figure: MCP Inspector Resources tab, with docs://documents listed under Resources and nothing listed under Resource Templates.]

  • Resources: Lists your direct (static) resources
  • Resource Templates: Lists templated resources that accept parameters

Click any resource to read it and see the exact response structure your client will receive. For a templated resource, you also need to supply a value for each parameter, such as doc_id.

[Figure: In the MCP Inspector Resources tab, reading docs://documents returns a JSON list of file names such as deposition.md and plan.md.]
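
The two Inspector sections mirror two protocol methods: resources/list for direct resources and resources/templates/list for templates. As a minimal sketch of why each resource shows up in only one section, the code below splits a hypothetical registry by checking for a placeholder in the URI. The registry, the helper names, and that check are assumptions, and optional fields such as mimeType are omitted.

```python
# Hypothetical registry: URI or URI template -> resource name
registered = {
    "docs://documents": "list_docs",
    "docs://documents/{doc_id}": "fetch_doc",
}


def is_template(uri: str) -> bool:
    # Assumption: any URI containing a {placeholder} is a template
    return "{" in uri


def list_resources() -> dict:
    """Simplified result shape of resources/list."""
    return {
        "resources": [
            {"uri": uri, "name": name}
            for uri, name in registered.items()
            if not is_template(uri)
        ]
    }


def list_templates() -> dict:
    """Simplified result shape of resources/templates/list."""
    return {
        "resourceTemplates": [
            {"uriTemplate": uri, "name": name}
            for uri, name in registered.items()
            if is_template(uri)
        ]
    }


print(list_resources())
print(list_templates())
```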

Key Points

  • Resources expose data, tools perform actions
  • Use direct resources for static data, templated resources for parameterized queries
  • MIME types help clients understand response format
  • The SDK handles serialization automatically
  • Parameter names in templated URIs become function arguments

Resources provide a clean way to make data available to MCP clients, supporting document mentions, file browsing, and any other feature that needs to fetch information from your server.