Adding MCP servers to Claude Code

Lesson 60 · 7 min

Claude Code has a built-in MCP client, so you can connect MCP servers to expand what Claude can do and tailor it to your development workflow.

How MCP Extends Claude

The Model Context Protocol (MCP) lets Claude Code reach external services and tools through MCP servers. Instead of relying only on Claude's built-in capabilities, you can add custom functionality by connecting servers that provide specific tools, resources, or integrations.

[Figure: The MCP client inside Claude Code connects to two separate MCP servers, each reaching its own outside service.]

Each MCP server can expose functionality to Claude through three main components: Tools (for taking actions), Prompts (for reusable templates), and Resources (for accessing data).
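
To make the three components concrete, here is a minimal sketch of how a server might answer a client asking what it offers. MCP messages use JSON-RPC 2.0, and tools/list, prompts/list, and resources/list are the protocol's discovery methods. The note-taking entries and the handle function are hypothetical, and the sketch skips the initialization handshake and the transport that a real server needs.

```python
import json

# Hypothetical catalog: one example entry per component type.
CATALOG = {
    "tools/list": {
        "tools": [{
            "name": "add_note",  # an action the model can take
            "description": "Save a short note",
            "inputSchema": {
                "type": "object",
                "properties": {"text": {"type": "string"}},
                "required": ["text"],
            },
        }]
    },
    "prompts/list": {
        # A reusable template.
        "prompts": [{"name": "summarize_notes", "description": "Summarize saved notes"}]
    },
    "resources/list": {
        # Readable data, identified by a URI.
        "resources": [{"uri": "notes://all", "name": "All notes"}]
    },
}


def handle(message: str) -> str:
    """Hypothetical helper: answer one JSON-RPC discovery request."""
    request = json.loads(message)
    reply = {"jsonrpc": "2.0", "id": request["id"]}
    result = CATALOG.get(request["method"])
    if result is None:
        # -32601 is the JSON-RPC code for an unknown method.
        reply["error"] = {"code": -32601, "message": "Method not found"}
    else:
        reply["result"] = result
    return json.dumps(reply)


# Ask for each component type in turn, as a client might after connecting.
for request_id, method in enumerate(CATALOG, start=1):
    print(handle(json.dumps({"jsonrpc": "2.0", "id": request_id, "method": method})))
```

In practice you would usually let an MCP SDK handle this message plumbing and only declare the tools, prompts, and resources themselves.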

Setting Up an MCP Server

To add an MCP server to Claude Code, register it from the command line with a name and the command that starts it:

bash
claude mcp add [server-name] [command-to-start-server]

For example, if you have a document processing server that starts with uv run main.py, you'd run:

bash
claude mcp add documents uv run main.py

Once the server is registered, Claude Code connects to it automatically at startup.
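
Registration amounts to saving the server's name along with the program and arguments used to launch it. The sketch below splits the example start command into that shape, assuming the common mcpServers layout with command and args fields. The server_entry helper is hypothetical, and the entry Claude Code actually stores may contain additional fields.

```python
import json
import shlex


def server_entry(name: str, start_command: str) -> dict:
    """Hypothetical helper: split a start command into program and arguments."""
    command, *args = shlex.split(start_command)
    return {name: {"command": command, "args": args}}


# Assumption: the "mcpServers" layout with "command" and "args" fields.
config = {"mcpServers": server_entry("documents", "uv run main.py")}
print(json.dumps(config))
# {"mcpServers": {"documents": {"command": "uv", "args": ["run", "main.py"]}}}
```

To check that a server was registered, run claude mcp list.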

Example: Document Processing

As a practical example, consider a tool that lets Claude read PDF and Word documents. If you build an MCP server with a "document_path_to_markdown" tool, you can ask Claude to convert a document's contents to markdown.

[Figure: Claude Code contains the MCP client, which calls the document_path_to_markdown tool on the custom MCP server.]
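
Here is one possible body for such a tool, as a simplified stand-in rather than the lesson's implementation. It uses only the standard library, handles only .docx files, and assumes headings use Word's default English style IDs (Heading1 through Heading6). The path parameter name is an assumption.

```python
import re
import xml.etree.ElementTree as ET
import zipfile
from pathlib import Path

# XML namespace used for the body of a .docx file.
W = "{http://schemas.openxmlformats.org/wordprocessingml/2006/main}"


def document_path_to_markdown(path: str) -> str:  # "path" is an assumed name
    """Convert the paragraphs and headings of a .docx file to markdown."""
    if Path(path).suffix.lower() != ".docx":
        raise ValueError("this sketch only handles .docx files")

    # A .docx file is a ZIP archive; the main text is in word/document.xml.
    with zipfile.ZipFile(path) as archive:
        root = ET.fromstring(archive.read("word/document.xml"))

    blocks = []
    for paragraph in root.iter(W + "p"):
        # Join the text runs that make up this paragraph.
        text = "".join(run.text or "" for run in paragraph.iter(W + "t"))
        if not text:
            continue  # skip empty paragraphs
        style = paragraph.find(W + "pPr/" + W + "pStyle")
        style_id = style.get(W + "val", "") if style is not None else ""
        # Assumption: headings use the style IDs Heading1 through Heading6.
        match = re.fullmatch(r"Heading([1-6])", style_id)
        prefix = "#" * int(match.group(1)) + " " if match else ""
        blocks.append(prefix + text)
    return "\n\n".join(blocks)
```

This version flattens tables and lists into plain paragraphs, so a real tool would likely delegate to a dedicated conversion library that also covers PDF.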

When you ask Claude to "Convert the tests/fixtures/mcp_docs.docx file to markdown", it automatically calls your custom tool to read the document and returns the converted content.

[Figure: Markdown output in the terminal, showing a table of user-controlled Prompts, application-controlled Resources, and model-controlled Tools.]
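
Behind that request, the MCP client sends the server a tools/call message naming the tool and its arguments, and the server replies with content blocks. The sketch below shows roughly what that exchange looks like. The argument name path, the call_tool helper, and the stub converter are assumptions for illustration; the stub does not read the file.

```python
import json


def stub_converter(path: str) -> str:
    """Hypothetical stand-in for real conversion; it does not open the file."""
    return "# Markdown for " + path


TOOLS = {"document_path_to_markdown": stub_converter}


def call_tool(request: dict) -> dict:
    """Hypothetical helper: run the named tool and wrap its text as a result."""
    params = request["params"]
    text = TOOLS[params["name"]](**params["arguments"])
    return {
        "jsonrpc": "2.0",
        "id": request["id"],  # the reply echoes the request id
        "result": {"content": [{"type": "text", "text": text}], "isError": False},
    }


request = {
    "jsonrpc": "2.0",
    "id": 1,
    "method": "tools/call",
    "params": {
        "name": "document_path_to_markdown",
        # Assumption: the tool's argument is called "path".
        "arguments": {"path": "tests/fixtures/mcp_docs.docx"},
    },
}
response = call_tool(request)
print(json.dumps(response, indent=2))
```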

Popular MCP Servers

[Figure: Table of six popular MCP servers and the functionality each adds to Claude, listed below.]

The MCP ecosystem includes servers for many common development tools and services:

  • sentry-mcp - Allows Claude to automatically discover and fix bugs logged in Sentry
  • playwright-mcp - Gives Claude browser automation capabilities for testing and troubleshooting
  • figma-context-mcp - Exposes Figma designs to Claude
  • mcp-atlassian - Allows Claude to access Confluence and Jira
  • firecrawl-mcp-server - Adds web scraping capabilities to Claude
  • slack-mcp - Allows Claude to post Slack messages or reply to specific threads

Building Your Development Workflow

MCP is most useful when you combine multiple servers that match your development process. For example, you might set up:

  • A Sentry server to fetch production error details
  • A Jira server to read ticket requirements
  • A Slack server to notify your team when work is complete
  • Custom servers for your internal tools and APIs

Together, these servers let Claude work directly with the tools and services you already use, making it a coding assistant tailored to your workflow.
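
Each server is registered separately, so a multi-server setup is a series of claude mcp add calls. This sketch prints one registration command per server. The server names and start commands are hypothetical placeholders, so check each server's documentation for its real launch command and any credentials it needs.

```python
import shlex

# Hypothetical names and start commands; replace them with real ones.
SERVERS = {
    "sentry": "uv run sentry_server.py",
    "jira": "uv run jira_server.py",
    "slack": "uv run slack_server.py",
    "internal": "uv run internal_server.py",
}


def add_command(name: str, start_command: str) -> str:
    """Hypothetical helper: build the registration command for one server."""
    # "--" keeps flags in the start command from being read as claude options.
    return shlex.join(["claude", "mcp", "add", name, "--", *shlex.split(start_command)])


# Print the commands for review instead of running them.
for name, start_command in SERVERS.items():
    print(add_command(name, start_command))
# First line: claude mcp add sentry -- uv run sentry_server.py
```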