When building AI agents, one crucial concept often gets overlooked: environment inspection. By default, Claude operates blindly. To work effectively, it needs a way to observe and understand the results of its actions.

Why Environment Inspection Matters

Think about how Claude works with computer use. Every time Claude performs an action like typing text or clicking a button, it immediately receives a screenshot showing what happened. That feedback is essential, because the screenshot is how Claude sees the state of the screen.

Claude uses the computer tool to type "Did you read @", and the returned screenshot shows "Did you re" in the page text box.

From Claude's perspective, clicking a button could navigate to a new page, open a menu, or trigger any number of other changes. Without seeing the result, Claude has no way to know whether its action succeeded or what state the environment is now in.
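
A minimal sketch of this act-then-observe loop might look like the following. FakeTextBox, type_and_verify, and the 10-character limit per call are hypothetical stand-ins, not part of the computer use tool, and reading a string takes the place of looking at a screenshot.

```python
class FakeTextBox:
    """Hypothetical stand-in for a text box on a page."""

    def __init__(self, max_chars_per_call=10):
        # Assumption: each call enters only a limited number of characters.
        self.max_chars_per_call = max_chars_per_call
        self.contents = ""

    def type_text(self, text):
        self.contents += text[: self.max_chars_per_call]

    def observe(self):
        # Plays the role of the screenshot returned after an action.
        return self.contents


def type_and_verify(box, target, max_attempts=5):
    """Type the target text, checking the box before every attempt."""
    for _ in range(max_attempts):
        seen = box.observe()
        if seen == target:
            return True
        if not target.startswith(seen):
            # The box holds something unexpected, so stop instead of guessing.
            return False
        # Type only the part that has not appeared yet.
        box.type_text(target[len(seen):])
    return box.observe() == target


blind = FakeTextBox()
blind.type_text("Did you read @")
print(blind.observe())  # Did you re

checked = FakeTextBox()
print(type_and_verify(checked, "Did you read @"))  # True
```

In a real interface, partial text could also mean the page has not finished updating, so it may be safer to wait and observe again before typing more.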

Reading Before Writing

The same principle applies to file operations. Before Claude modifies a file, it needs to know the file's current contents. This might seem obvious, but it's a pattern you should always follow when building agents.

Asked to add an "/items" route, Claude reads 31 lines of main.py, then updates it with 5 additions defining get_items.

In the example above, when asked to add a new route to a Python file, Claude first reads the existing code to understand the current structure. Only then can it safely make the requested changes without breaking existing functionality.
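
One way to encourage this pattern is to enforce it in the tools themselves. The sketch below is an illustration under assumptions: FileTools, read_file, append_to_file, and the file contents are all hypothetical, and the decorator style of the route is a guess, since the framework is not specified.

```python
import tempfile
from pathlib import Path


class FileTools:
    """Hypothetical file tools that refuse to edit a file Claude has not read."""

    def __init__(self):
        self.last_seen = {}  # Maps each path to the text last shown to Claude.

    def read_file(self, path):
        path = Path(path).resolve()
        text = path.read_text()
        self.last_seen[path] = text
        return text

    def append_to_file(self, path, addition):
        path = Path(path).resolve()
        if path not in self.last_seen:
            return "Error: read the file before editing it."
        current = path.read_text()
        if current != self.last_seen[path]:
            return "Error: the file changed since it was read."
        updated = current + addition
        path.write_text(updated)
        self.last_seen[path] = updated
        return "OK"


# Assumption: placeholder route text, used only as a string to append.
ROUTE = '\n@app.get("/items")\ndef get_items():\n    return []\n'

with tempfile.TemporaryDirectory() as folder:
    main_py = Path(folder) / "main.py"
    main_py.write_text("# existing application code\n")
    tools = FileTools()
    first = tools.append_to_file(main_py, ROUTE)
    tools.read_file(main_py)
    second = tools.append_to_file(main_py, ROUTE)

print(first)   # Error: read the file before editing it.
print(second)  # OK
```

Returning the error as text, rather than raising an exception, lets you pass it back to Claude as a tool result so it can read the file and try again.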

System Prompts for Environment Inspection

You can use the system prompt to tell Claude when and how to inspect its environment. This is especially important for complex tasks like video generation, where a command can finish without errors and still produce the wrong output.

Claude is sent a task (create a video on Python and post it to social media), tools such as bash, and a system prompt.
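
As a rough sketch, those three pieces could be assembled into one request like this. The layout assumes the Anthropic Messages API with a custom tool definition; the prompt wording, the tool schema, the build_request helper, the token limit, and the model name are illustrative assumptions.

```python
# Assumption: example wording for an inspection-focused system prompt.
SYSTEM_PROMPT = (
    "After every command, inspect its output before continuing. "
    "Do not report the task as complete until you have compared "
    "the result against the original requirements."
)

# Assumption: a custom tool definition that your own code would execute.
BASH_TOOL = {
    "name": "bash",
    "description": "Run a shell command and return its output.",
    "input_schema": {
        "type": "object",
        "properties": {"command": {"type": "string"}},
        "required": ["command"],
    },
}


def build_request(task, model):
    """Hypothetical helper that combines the task, tools, and system prompt."""
    return {
        "model": model,
        "max_tokens": 1024,  # Assumption: arbitrary limit for illustration.
        "system": SYSTEM_PROMPT,
        "tools": [BASH_TOOL],
        "messages": [{"role": "user", "content": task}],
    }


request = build_request(
    "Create a video on Python and post it to social media.",
    "your-model-name",  # Placeholder, not a real model ID.
)
```

Keeping the inspection rules in the system prompt means they apply to every task the agent receives, without being repeated in each user message.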

Consider a video creation agent that needs to:

  • Generate video content using tools like FFmpeg
  • Verify that audio dialogue is placed correctly
  • Check that visual elements appear as expected

You might include system prompt instructions like:

  • Use the bash tool to run whisper.cpp and generate caption files with timestamps to verify dialogue placement
  • Use FFmpeg to extract screenshots from the video at regular intervals to visually inspect the output
  • Compare the generated content against the original requirements
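
The checks behind these instructions can be sketched in code. This example assumes the captions are in SRT format, and the function names, file names, caption text, expected times, and one-second tolerance are all made up for illustration. It builds an FFmpeg screenshot command without running it, then compares caption start times against the expected dialogue placement.

```python
import re

# Matches the start time of an SRT timing line such as 00:00:09,000 --> ...
START_TIME = re.compile(r"(\d+):(\d+):(\d+),(\d+) --> ")


def screenshot_command(video, every_seconds, pattern):
    """Build an FFmpeg command that saves one frame every N seconds."""
    return ["ffmpeg", "-i", video, "-vf", f"fps=1/{every_seconds}", pattern]


def parse_srt(text):
    """Return (start_seconds, caption_text) for each cue in well-formed SRT."""
    cues = []
    for block in text.strip().split("\n\n"):
        lines = block.splitlines()
        h, m, s, ms = map(int, START_TIME.match(lines[1]).groups())
        cues.append((h * 3600 + m * 60 + s + ms / 1000, " ".join(lines[2:])))
    return cues


def check_dialogue(cues, expected, tolerance=1.0):
    """List expected phrases that are missing or start at the wrong time."""
    problems = []
    for phrase, wanted in expected:
        starts = [t for t, text in cues if phrase.lower() in text.lower()]
        if not starts:
            problems.append(f"missing: {phrase}")
        elif min(abs(t - wanted) for t in starts) > tolerance:
            problems.append(f"misplaced: {phrase}")
    return problems


# Assumption: invented captions and requirements, not real tool output.
CAPTIONS = """1
00:00:00,500 --> 00:00:02,000
Welcome to Python.

2
00:00:09,000 --> 00:00:11,000
Let's write a loop.
"""
EXPECTED = [
    ("welcome to python", 0.0),
    ("write a loop", 5.0),
    ("thanks for watching", 20.0),
]

command = screenshot_command("video.mp4", 5, "frame_%03d.png")
problems = check_dialogue(parse_srt(CAPTIONS), EXPECTED)
print(problems)  # ['misplaced: write a loop', 'missing: thanks for watching']
```

Transcription is rarely word-for-word, so a real check would probably need looser matching than an exact substring.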

Benefits of Environment Inspection

When Claude can inspect its environment, several things improve:

  • Better progress tracking - Claude can gauge how close it is to completing a task
  • Error handling - Unexpected results can be detected and corrected
  • Quality assurance - Output can be verified before considering a task complete
  • Adaptive behavior - Claude can adjust its approach based on what it observes
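
A small inspect-and-fix loop can show how these benefits fit together. Everything here is a hypothetical sketch: the checks, the thresholds, and the video dictionary are assumptions, and a lookup table of fixes stands in for Claude deciding what to do next.

```python
# Assumption: two invented requirements for a generated video.
CHECKS = {
    "has_audio": lambda video: video["has_audio"],
    "long_enough": lambda video: video["seconds"] >= 30,
}

# Assumption: canned fixes standing in for Claude's next action.
FIXES = {
    "has_audio": lambda video: video.update(has_audio=True),
    "long_enough": lambda video: video.update(seconds=video["seconds"] + 10),
}


def run_until_verified(video, max_rounds=5):
    """Inspect, fix what failed, and repeat until every check passes."""
    log = []
    for _ in range(max_rounds):
        # Error handling: detect which requirements are not met.
        failed = [name for name, check in CHECKS.items() if not check(video)]
        # Progress tracking: record how many checks pass.
        log.append(f"{len(CHECKS) - len(failed)}/{len(CHECKS)} checks passing")
        if not failed:
            # Quality assurance: report success only after verification.
            return True, log
        # Adaptive behavior: act only on what the inspection found.
        for name in failed:
            FIXES[name](video)
    return False, log


done, log = run_until_verified({"has_audio": False, "seconds": 15})
print(done)  # True
print(log)   # ['0/2 checks passing', '1/2 checks passing', '2/2 checks passing']
```

The round limit keeps the agent from looping forever when a fix never satisfies its check.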

Practical Implementation

When designing your own agents, always ask: "How will Claude know if this action worked?" Whether you're working with files, APIs, or user interfaces, provide tools and instructions that let Claude observe the results of its actions.

This might mean:

  • Reading file contents before modifications
  • Taking screenshots after UI interactions
  • Checking API responses for expected data
  • Validating generated content against requirements
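
Taking API responses as one case, a tool could summarize what it observed instead of returning nothing. This is a minimal sketch that assumes a JSON object response; describe_response, the field names, and the sample bodies are hypothetical.

```python
import json


def describe_response(status, body, required_fields):
    """Hypothetical helper that turns an API response into feedback for Claude."""
    if not 200 <= status < 300:
        return f"FAILED: HTTP status {status}"
    try:
        data = json.loads(body)
    except json.JSONDecodeError:
        return "FAILED: body is not valid JSON"
    if not isinstance(data, dict):
        return "FAILED: expected a JSON object"
    # A success status alone does not prove the expected data came back.
    missing = [field for field in required_fields if field not in data]
    if missing:
        return "FAILED: missing fields: " + ", ".join(missing)
    return "OK"


# Assumption: invented field names and response bodies.
REQUIRED = ["id", "url"]
print(describe_response(200, '{"id": 1, "url": "/posts/1"}', REQUIRED))  # OK
print(describe_response(200, '{"id": 1}', REQUIRED))  # FAILED: missing fields: url
```

A specific failure message gives Claude something concrete to act on, which answers the question of how it will know whether the action worked.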

Environment inspection transforms Claude from a blind executor of commands into an agent that checks the results of its actions and adapts to its working environment.