Extended thinking is a reasoning feature that gives Claude room to work through complex problems before generating a final response. Think of it as Claude's "scratch paper": you can see the reasoning that leads to the answer, which improves transparency and often produces higher-quality responses.

How Extended Thinking Works

When extended thinking is enabled, Claude's response changes from a single text block to a structured response with two parts, a thinking block followed by a text block:

[Figure: Our server sends "Write a short guide on recursion", and Claude's assistant message contains a thinking block followed by a text block.]

With thinking enabled, you get both the reasoning process and the final answer:

[Figure: Assistant message JSON with a thinking block (signature token highlighted) followed by a text block, "A Guide to Recursion".]
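
Because the first block is no longer the answer, your code should select blocks by type. Here is a minimal sketch, assuming the message content is available as plain dictionaries; the split_blocks helper and the sample values are hypothetical.

```python
def split_blocks(content):
    """Hypothetical helper: return (thinking, answer) from content blocks."""
    thinking = [b["thinking"] for b in content if b["type"] == "thinking"]
    answer = [b["text"] for b in content if b["type"] == "text"]
    return "\n".join(thinking), "\n".join(answer)


# Hypothetical sample content; the signature is a placeholder, not a real token
content = [
    {
        "type": "thinking",
        "thinking": "Start with the base case.",
        "signature": "placeholder",
    },
    {"type": "text", "text": "A Guide to Recursion"},
]

thinking, answer = split_blocks(content)
print(answer)  # A Guide to Recursion
```

Filtering on type rather than position means the same code works whether thinking is on or off.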

The key benefits include:

  • Better reasoning capabilities for complex tasks
  • Increased accuracy on difficult problems
  • Transparency into Claude's thought process

However, there are important trade-offs:

  • Higher costs (you pay for thinking tokens)
  • Increased latency (thinking takes time)
  • More complex response handling in your code
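
The cost trade-off is easy to estimate. This rough sketch assumes thinking tokens are billed at the same rate as other output tokens; the output_cost helper, the token counts, and the price are made-up values for illustration.

```python
def output_cost(answer_tokens, thinking_tokens, price_per_million):
    """Hypothetical helper: output cost for one response.

    Assumption: thinking tokens are billed like other output tokens.
    """
    return (answer_tokens + thinking_tokens) * price_per_million / 1_000_000


PRICE = 10.0  # made-up price per million output tokens

without_thinking = output_cost(500, 0, PRICE)
with_thinking = output_cost(500, 1000, PRICE)
print(f"{with_thinking / without_thinking:.1f}x")  # 3.0x
```

With these numbers, the same 500-token answer costs three times as much in output tokens.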

When to Use Extended Thinking

Let your prompt evaluations decide. Run your prompts without thinking first. If accuracy still falls short of your requirements after you've optimized the prompt, consider enabling extended thinking. It's a tool for when standard prompting isn't quite getting you there.
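
That decision rule can be sketched in a few lines. The should_try_thinking function, the pass/fail scoring, and the 0.9 accuracy target are assumptions for illustration; your own evaluation may score responses differently.

```python
def should_try_thinking(baseline_results, target_accuracy, prompt_optimized):
    """Hypothetical rule: baseline_results holds 1 (pass) or 0 (fail) per case,
    collected from an evaluation run with thinking disabled."""
    accuracy = sum(baseline_results) / len(baseline_results)
    # Only reach for thinking once prompt optimization has been exhausted
    return prompt_optimized and accuracy < target_accuracy


results = [1, 1, 0, 1, 0]  # made-up evaluation results: 60% accuracy

print(should_try_thinking(results, 0.9, prompt_optimized=False))  # False
print(should_try_thinking(results, 0.9, prompt_optimized=True))  # True
```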

Response Structure and Security

For security, each thinking block in the response includes a signature:

[Figure: Assistant message JSON with the signature token highlighted in the thinking block, followed by a text block, "A Guide to Recursion".]

The signature is a cryptographic token that lets the API verify you haven't modified the thinking text when you send it back. This prevents developers from tampering with Claude's reasoning, which could steer the model in unsafe directions.
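
In practice, this means storing the assistant's blocks exactly as you received them. A minimal sketch, assuming dictionary-style blocks; the add_assistant_turn helper and the sample values are hypothetical.

```python
import copy


def add_assistant_turn(messages, content):
    """Hypothetical helper: store the assistant's blocks unmodified."""
    # A deep copy keeps later edits to content out of the saved history
    messages.append({"role": "assistant", "content": copy.deepcopy(content)})


messages = [{"role": "user", "content": "Write a short guide on recursion"}]

# Hypothetical response blocks; the signature is a placeholder
content = [
    {"type": "thinking", "thinking": "Plan the guide.", "signature": "placeholder"},
    {"type": "text", "text": "A Guide to Recursion"},
]
add_assistant_turn(messages, content)

content[0]["thinking"] = "shortened for display"
print(messages[1]["content"][0]["thinking"])  # Plan the guide.
```

Any trimming or formatting for your UI then happens outside the history, so the thinking text still matches its signature.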

Redacted Thinking

Sometimes you'll receive a redacted thinking block instead of readable reasoning text.

This happens when internal safety systems flag Claude's thinking. The redacted block contains the actual thinking in encrypted form, so you can pass the complete message back to Claude in later turns of the conversation without losing context.
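
One way to display such a message is to show a short notice in place of the encrypted content. This sketch assumes redacted blocks have type "redacted_thinking" and carry their payload in a data field; the render function and the notice text are hypothetical.

```python
def render(content):
    """Hypothetical helper: turn content blocks into user-facing lines."""
    lines = []
    for block in content:
        if block["type"] == "thinking":
            lines.append("Reasoning: " + block["thinking"])
        elif block["type"] == "redacted_thinking":  # assumed type name
            # The payload is encrypted, so there is nothing readable to show
            lines.append("Reasoning: [redacted]")
        elif block["type"] == "text":
            lines.append(block["text"])
    return lines


# Hypothetical message; the data value is a placeholder
content = [
    {"type": "redacted_thinking", "data": "placeholder"},
    {"type": "text", "text": "A Guide to Recursion"},
]
print(render(content))  # ['Reasoning: [redacted]', 'A Guide to Recursion']
```

The function only reads the blocks, so the original message is still intact to send back.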

Implementation

To enable extended thinking in your code, add two parameters, thinking and thinking_budget, to your chat function:

python
def chat(
    messages,
    system=None,
    temperature=1.0,
    stop_sequences=[],
    tools=None,
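    thinking=False,  # turn extended thinking on or off
    thinking_budget=1024,  # maximum tokens Claude can use for reasoning
):
    ...  # existing function body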

The thinking budget (budget_tokens in the request) sets the maximum number of tokens Claude can use for reasoning. The minimum budget_tokens value is 1024, and your max_tokens parameter must be greater than budget_tokens because the thinking tokens count toward max_tokens.
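
You can check both constraints before sending a request. A small sketch; the validate_thinking_config function and its error messages are hypothetical, not part of the API.

```python
MIN_BUDGET_TOKENS = 1024


def validate_thinking_config(budget_tokens, max_tokens):
    """Hypothetical pre-flight check for the two budget rules."""
    if budget_tokens < MIN_BUDGET_TOKENS:
        raise ValueError(f"budget_tokens must be at least {MIN_BUDGET_TOKENS}")
    if max_tokens <= budget_tokens:
        raise ValueError("max_tokens must be greater than budget_tokens")


validate_thinking_config(budget_tokens=1024, max_tokens=2024)  # passes silently

try:
    validate_thinking_config(budget_tokens=1024, max_tokens=1024)
except ValueError as error:
    print(error)  # max_tokens must be greater than budget_tokens
```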

Add the thinking parameter to your API request as an object with type set to "enabled" and a budget_tokens value, and raise max_tokens so it's greater than budget_tokens:

python
if thinking:
    # Leave 1000 tokens beyond the thinking budget for the final answer
    params["max_tokens"] = thinking_budget + 1000
    params["thinking"] = {
        "type": "enabled",
        "budget_tokens": thinking_budget,
    }

Then call your chat function with thinking enabled:

python
chat(messages, thinking=True)
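
The pieces above might fit together as in this trimmed-down sketch. Passing in client and model, the 1000-token default, and the stub client are assumptions made so the example runs offline; it also omits the system, temperature, stop_sequences, and tools parameters.

```python
from types import SimpleNamespace


def chat(client, model, messages, thinking=False, thinking_budget=1024):
    # Assumption: 1000 is the default max_tokens when thinking is off
    params = {"model": model, "max_tokens": 1000, "messages": messages}
    if thinking:
        params["max_tokens"] = thinking_budget + 1000
        params["thinking"] = {"type": "enabled", "budget_tokens": thinking_budget}
    return client.messages.create(**params)


# Hypothetical stub that echoes the request instead of calling the API
stub = SimpleNamespace(messages=SimpleNamespace(create=lambda **params: params))

messages = [{"role": "user", "content": "Write a short guide on recursion"}]
request = chat(stub, "placeholder-model", messages, thinking=True)
print(request["max_tokens"])  # 2024
print(request["thinking"])  # {'type': 'enabled', 'budget_tokens': 1024}
```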

Testing Redacted Responses

For testing, you can force Claude to return a redacted thinking block by sending a special trigger string. Use it to confirm that your application handles redacted responses without crashing.
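
As an offline complement to the trigger string, you could run your response handlers against a hand-built fixture. This sketch assumes a "redacted_thinking" block type with a data field; the fixture and all three functions are hypothetical.

```python
# Hypothetical fixture; block type and data field are assumptions
REDACTED = [
    {"type": "redacted_thinking", "data": "placeholder"},
    {"type": "text", "text": "A Guide to Recursion"},
]


def naive_answer(content):
    # Fragile: assumes the first block is always text
    return content[0]["text"]


def safe_answer(content):
    # Robust: ignores every block that is not text
    return "".join(b["text"] for b in content if b["type"] == "text")


def survives(handler, content):
    """Return True if the handler runs without a lookup error."""
    try:
        handler(content)
    except (KeyError, IndexError):
        return False
    return True


print(survives(naive_answer, REDACTED))  # False
print(survives(safe_answer, REDACTED))  # True
```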

Extended thinking is valuable when Claude needs to tackle complex reasoning tasks, but use it judiciously given its cost and latency. Start with standard prompting, optimize thoroughly, then add thinking when you need the extra reasoning capability.