When you combine tool use with streaming, you receive a tool's arguments in pieces as Claude generates them instead of waiting for the full response. This makes your application feel more responsive, but the timing of those pieces depends on how the API buffers and validates them behind the scenes.

Basic Tool Streaming

With streaming enabled, the API sends back different types of events as Claude works through your request. You're already familiar with events like ContentBlockDelta for regular text generation. For tool use, you'll also need to handle a new event type called InputJsonEvent, which the Python SDK's streaming helper emits as tool arguments arrive.

Figure: Claude's streaming events in order, from MessageStart to MessageStop, with the ContentBlockDelta events holding the text.
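
At the raw event level, text and tool arguments both arrive as content_block_delta events and differ only in the type of their delta. The following is a minimal sketch of routing the two. It assumes events have already been decoded into plain dictionaries; collect_blocks, the save_article tool name, and the trimmed sample events are hypothetical.

```python
import json


def collect_blocks(events):
    """Hypothetical helper: rebuild each content block from raw stream events."""
    kinds = {}     # block index -> "text" or "tool_use"
    buffers = {}   # block index -> text accumulated so far
    finished = []
    for event in events:
        if event["type"] == "content_block_start":
            kinds[event["index"]] = event["content_block"]["type"]
            buffers[event["index"]] = ""
        elif event["type"] == "content_block_delta":
            delta = event["delta"]
            if delta["type"] == "text_delta":
                buffers[event["index"]] += delta["text"]
            elif delta["type"] == "input_json_delta":
                buffers[event["index"]] += delta["partial_json"]
        elif event["type"] == "content_block_stop":
            raw = buffers.pop(event["index"])
            if kinds.pop(event["index"]) == "tool_use":
                # Parse tool arguments only once the block has closed
                finished.append(json.loads(raw or "{}"))
            else:
                finished.append(raw)
    return finished


# Assumed sample events, trimmed to the fields this sketch reads
events = [
    {"type": "message_start"},
    {"type": "content_block_start", "index": 0, "content_block": {"type": "text"}},
    {"type": "content_block_delta", "index": 0,
     "delta": {"type": "text_delta", "text": "Saving it now."}},
    {"type": "content_block_stop", "index": 0},
    {"type": "content_block_start", "index": 1,
     "content_block": {"type": "tool_use", "name": "save_article"}},
    {"type": "content_block_delta", "index": 1,
     "delta": {"type": "input_json_delta", "partial_json": '{"title": "Vector'}},
    {"type": "content_block_delta", "index": 1,
     "delta": {"type": "input_json_delta", "partial_json": ' Storage"}'}},
    {"type": "content_block_stop", "index": 1},
    {"type": "message_stop"},
]

print(collect_blocks(events))  # ['Saving it now.', {'title': 'Vector Storage'}]
```

Keeping one buffer per block index prevents the arguments of separate tool calls in the same response from being mixed together.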

Each InputJsonEvent contains two key properties:

  • partial_json - A chunk of JSON representing part of the tool arguments
  • snapshot - The cumulative JSON built up from all chunks received so far

Here's how you handle these events in your streaming pipeline:

python
for chunk in stream:
    if chunk.type == "input_json":
        # Process the partial JSON chunk
        print(chunk.partial_json)
        # Or use the complete snapshot so far
        current_args = chunk.snapshot

Figure: With streaming turned on, three InputJsonEvent events arrive, and their partial_json chunks build up the title "Vector Storage" in the snapshot.
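
To see how fragments turn into a snapshot, here is a small offline sketch of the "Vector Storage" example. The chunk boundaries are assumed.

```python
# Assumed split points for three partial_json values
partial_chunks = ['{"title": "Vec', "tor Sto", 'rage"}']

buffer = ""
snapshots = []
for partial_json in partial_chunks:
    buffer += partial_json    # the JSON grows with each chunk
    snapshots.append(buffer)  # cumulative JSON from all chunks so far

for snapshot in snapshots:
    print(snapshot)
# {"title": "Vec
# {"title": "Vector Sto
# {"title": "Vector Storage"}
```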

How JSON Validation Works

By default, the Anthropic API doesn't send you each chunk of tool arguments the moment Claude generates it. Instead, it buffers the chunks and validates them first.

Figure: Our server sends save_article_schema and a user message; the Anthropic API shows the chunks "abstract", "This paper", and "pre".

The API waits for each top-level key-value pair to be complete before sending its chunks. For example, if your tool expects this structure:

json
{
  "abstract": "This paper presents a novel...",
  "meta": {
    "word_count": 847,
    "review": "This paper introduces QuanNet..."
  }
}

The API will:

  1. Wait until the entire abstract value is complete
  2. Validate that key-value pair against your schema
  3. Send all the buffered chunks for abstract at once
  4. Repeat the process for the meta object

Figure: Four buffered chunks join into one "abstract" key and value, which the Anthropic API checks against save_article_schema.
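
As a rough illustration of checking a single key-value pair, the sketch below parses one fragment and compares its top-level type with the schema. The contents of save_article_schema are assumed from the JSON structure in this section, and check_pair is a hypothetical simplification, not the API's validator.

```python
import json

# Assumed definition, inferred from the example arguments
save_article_schema = {
    "name": "save_article",
    "description": "Save an article's abstract and metadata.",
    "input_schema": {
        "type": "object",
        "properties": {
            "abstract": {"type": "string"},
            "meta": {
                "type": "object",
                "properties": {
                    "word_count": {"type": "integer"},
                    "review": {"type": "string"},
                },
            },
        },
        "required": ["abstract", "meta"],
    },
}

PY_TYPES = {"string": str, "object": dict, "integer": int}


def check_pair(fragment, tool):
    """Hypothetical check: is fragment one complete pair of the expected type?"""
    try:
        # Wrap the pair in braces so it can be parsed as a standalone object
        pair = json.loads("{" + fragment + "}")
    except json.JSONDecodeError:
        return False  # Incomplete or malformed
    if len(pair) != 1:
        return False
    key, value = next(iter(pair.items()))
    spec = tool["input_schema"]["properties"].get(key)
    # Only the top-level type is checked; nested fields are ignored
    return spec is not None and isinstance(value, PY_TYPES[spec["type"]])


print(check_pair('"abstract": "This paper pre', save_article_schema))        # False
print(check_pair('"abstract": "This paper presents"', save_article_schema))  # True
```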

This validation process explains why you see delays followed by bursts of text, even with streaming enabled. The chunks are being held back until a complete, valid top-level key-value pair is ready.

Figure: The API buffers four chunks until the top-level "abstract" key-value pair is valid, then sends all four to our server.
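
One way to picture the bursts is a toy model that holds chunks until a top-level pair ends. This is a sketch of the behavior described here, not the API's implementation: buffer_by_top_level_pair and the chunk boundaries are hypothetical, and the validation step is left out.

```python
def buffer_by_top_level_pair(chunks):
    """Hypothetical model: yield groups of chunks, one per finished top-level pair."""
    pending = []
    depth = 0          # nesting level of objects and arrays
    in_string = False
    escaped = False
    for chunk in chunks:
        pending.append(chunk)
        pair_done = False
        for ch in chunk:
            if in_string:
                # Ignore structural characters inside string values
                if escaped:
                    escaped = False
                elif ch == "\\":
                    escaped = True
                elif ch == '"':
                    in_string = False
            elif ch == '"':
                in_string = True
            elif ch in "{[":
                depth += 1
            elif ch in "}]":
                depth -= 1
                if depth == 0:
                    pair_done = True  # Outer object closed, so the last pair is done
            elif ch == "," and depth == 1:
                pair_done = True      # A comma at depth 1 ends a top-level pair
        if pair_done:
            yield pending
            pending = []
    if pending:
        yield pending  # Flush leftovers if the stream ended early


# Assumed chunk boundaries for the example arguments
chunks = [
    '{"abstract": ',
    '"This paper ',
    "pre",
    'sents a novel...",',
    ' "meta": {"word_count": 847,',
    ' "review": "This paper introduces QuanNet..."}',
    "}",
]

bursts = list(buffer_by_top_level_pair(chunks))
print([len(burst) for burst in bursts])  # [4, 3]
```

The comma after word_count sits inside meta, so it does not release anything. In this model, the word count only arrives once the whole meta object is finished.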

Fine-Grained Tool Calling

If you need faster, more granular streaming, perhaps to show users immediate updates or to start processing partial arguments early, you can enable fine-grained tool calling (called fine-grained tool streaming in the Anthropic documentation).

Figure: The Anthropic API sends groups of partial JSON chunks to the server, each group ending mid-value rather than at a key boundary.

Fine-grained tool calling does one main thing: it disables the API-side buffering and JSON validation of tool arguments. This means:

  • You get chunks as soon as Claude generates them
  • There are no buffering delays between top-level keys
  • Tool arguments stream continuously, much like regular text
  • Critical: the final arguments may not be valid JSON, so your code must handle that case

Enable it by setting eager_input_streaming to True on the tool:

python
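# Assumes run_conversation, messages, and save_article_schema are defined in your application
run_conversation(
    messages,
    # Copy the tool definition and add the flag, leaving the original unchanged
    tools=[{**save_article_schema, "eager_input_streaming": True}],
)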
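
Because the flag is set on the tool definition, you can opt in only the tools that benefit from it. A minimal sketch, where with_eager_streaming and both tool definitions are hypothetical:

```python
def with_eager_streaming(tools, names):
    """Hypothetical helper: enable the flag only for tools whose name is in names."""
    return [
        {**tool, "eager_input_streaming": True} if tool["name"] in names else tool
        for tool in tools
    ]


# Assumed tool definitions, trimmed to a name and an empty schema
tools = [
    {"name": "save_article", "input_schema": {"type": "object"}},
    {"name": "get_status", "input_schema": {"type": "object"}},
]

request_tools = with_eager_streaming(tools, {"save_article"})
print([t.get("eager_input_streaming", False) for t in request_tools])  # [True, False]
```

Tools with long arguments are the natural candidates, while tools with short arguments can keep the default validation.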

With fine-grained tool calling, you might receive a word_count value much earlier in the stream, without waiting for the entire meta object to be completed.
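
Since a chunk can end in the middle of a value, reading a field early takes some care. The sketch below pulls word_count out of the raw buffer with a regular expression; first_word_count and the chunk boundaries are hypothetical.

```python
import re

# Require a trailing comma or brace so a half-streamed number is not accepted
WORD_COUNT = re.compile(r'"word_count"\s*:\s*(\d+)\s*[,}]')


def first_word_count(chunks):
    """Hypothetical helper: return (chunk index, value) once word_count is complete."""
    buffer = ""
    for index, chunk in enumerate(chunks):
        buffer += chunk
        match = WORD_COUNT.search(buffer)
        if match:
            return index, int(match.group(1))
    return None  # The field never appeared as a complete integer


# Assumed fine-grained chunks; the number 847 is split across two of them
chunks = [
    '{"abstract": "This paper presents a novel...",',
    ' "meta": {"word_count": 8',
    "47",
    ', "review": "This paper ',
    'introduces QuanNet..."}}',
]

print(first_word_count(chunks))  # (3, 847)
```

The value becomes available while review is still streaming. A regular expression like this would also match a word_count key in a different object, so treat the early value as a preview and parse the full arguments at the end.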

Handling Invalid JSON

When using fine-grained tool calling, Claude might generate invalid JSON, such as "word_count": undefined instead of a number. Your application needs to catch the resulting parse error rather than crash:

python
try:
    parsed_args = json.loads(chunk.snapshot)
except json.JSONDecodeError:
    # Handle invalid JSON appropriately
    print("Received invalid JSON, continuing...")

Without fine-grained tool calling, the API's validation would catch this error and might wrap the problematic value in a string. The result parses as JSON, but it might not match the types your schema expects.
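
Both failure modes, unparseable JSON and a value of the wrong type, can be handled in one place. One possible approach is to report the problem back to Claude as a tool_result block marked with is_error so it can try again. In this sketch, parse_tool_input, the error messages, and the example ID are hypothetical, and only word_count is checked.

```python
import json


def parse_tool_input(tool_use_id, raw_json):
    """Hypothetical helper: return (args, None) on success or (None, error_block)."""
    try:
        args = json.loads(raw_json)
    except json.JSONDecodeError as exc:
        problem = f"Tool input was not valid JSON: {exc.msg}"
    else:
        meta = args.get("meta") if isinstance(args, dict) else None
        word_count = meta.get("word_count") if isinstance(meta, dict) else None
        # bool is a subclass of int in Python, so exclude it explicitly
        if isinstance(word_count, int) and not isinstance(word_count, bool):
            return args, None
        problem = "meta.word_count must be an integer"
    return None, {
        "type": "tool_result",
        "tool_use_id": tool_use_id,
        "content": problem,
        "is_error": True,
    }


samples = [
    '{"meta": {"word_count": 847}}',          # valid
    '{"meta": {"word_count": undefined}}',    # invalid JSON
    '{"meta": {"word_count": "undefined"}}',  # valid JSON, wrong type
]

# "example_id" is a placeholder for the id of the tool_use block
results = [parse_tool_input("example_id", raw) for raw in samples]
print([error is None for _, error in results])  # [True, False, False]
```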

When to Use Fine-Grained Tool Calling

Consider enabling fine-grained tool calling when:

  • You need to show users real-time progress on tool argument generation
  • You want to start processing partial tool arguments as quickly as possible
  • The buffering delays hurt your user experience
  • You're comfortable implementing robust JSON error handling

For most applications, the default behavior with validation is adequate. When you need the extra responsiveness, fine-grained tool calling delivers chunks as fast as Claude generates them, at the cost of validating the JSON yourself.