Building a custom prompt evaluation workflow starts with drafting a prompt and then generating test data to measure how well it performs. Let's walk through setting up an evaluation system for a prompt that helps users write AWS-specific code.

Setting Up the Goal

Our prompt needs to assist users in writing three specific types of output for AWS use cases:

  • Python code
  • JSON configuration files
  • Regular expressions

The key requirement is that when a user requests help with a task, we return clean output in one of these formats without any extra explanations, headers, or footers.
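
One way to make "clean output" concrete is to ask whether the response parses as-is in the requested format. Here's a minimal sketch of that check using Python's standard parsers. The helper name is_clean_output, the format labels, and the sample responses are assumptions made up for illustration.

```python
import ast
import json
import re

# Hypothetical format labels mapped to standard-library parsers.
PARSERS = {"python": ast.parse, "json": json.loads, "regex": re.compile}


def is_clean_output(text, fmt):
    """Hypothetical helper: True if text parses as-is in the given format."""
    parse = PARSERS[fmt]
    try:
        parse(text)
    except (SyntaxError, ValueError, re.error):
        # SyntaxError: bad Python. ValueError: bad JSON. re.error: bad regex.
        return False
    return True


# Made-up responses: the same JSON with and without a chatty header.
clean = '{"Region": "us-east-1"}'
chatty = 'Here is your config:\n{"Region": "us-east-1"}'

print(is_clean_output(clean, "json"))   # True
print(is_clean_output(chatty, "json"))  # False
```

The check is weakest for regular expressions, since most ordinary sentences also compile as valid patterns.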

[Figure: the goal, input, and output for the AWS code prompt, alongside the prompt labeled Prompt v1, which is shown in the code below.]

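Here's our starting prompt (version 1), with task set to a sample value so the snippet runs on its own:

python
# Sample task; during evaluation this value comes from the dataset
task = "Create a Python function to extract the AWS account ID from an ARN"
prompt = f"""
Please provide a solution to the following task:
{task}
"""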

Creating an Evaluation Dataset

An evaluation dataset contains inputs that we'll feed into our prompt. For each combination of prompt and input, we'll run the prompt and analyze the results.
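
That "every prompt against every input" step can be sketched as a nested loop. In this rough outline, run_eval, the "v2" prompt, the sample inputs, and fake_model (a stand-in so the code runs without an API call) are all hypothetical.

```python
def run_eval(prompt_templates, inputs, call_model):
    """Hypothetical helper: run each prompt template against each input."""
    results = []
    for name, template in prompt_templates.items():
        for task in inputs:
            # Fill the template, call the model, and keep the output for analysis.
            output = call_model(template.format(task=task))
            results.append({"prompt": name, "task": task, "output": output})
    return results


def fake_model(prompt):
    """Stand-in for a real Claude call; echoes the last line of the prompt."""
    return prompt.strip().splitlines()[-1]


templates = {
    "v1": "Please provide a solution to the following task:\n{task}",
    "v2": "Reply with code only.\n{task}",  # hypothetical second version
}
inputs = ["Write a regex for an ARN", "Write a JSON bucket policy"]  # made up

results = run_eval(templates, inputs, fake_model)
print(len(results))  # 4 (2 prompts x 2 inputs)
```

Recording the prompt name and task next to each output makes it easier to compare prompt versions on the same input.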

Our dataset will be an array of JSON objects, where each object contains a "task" property describing what we want Claude to accomplish. We can either create this dataset by hand or generate it automatically using Claude.

[Figure: a JSON array of task objects, such as "Create a Python function to extract the AWS account ID from an ARN", followed by many more.]
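
A hand-written dataset in this shape might look like the sketch below. The first task is the ARN example; the other two are assumptions, added only to give the JSON and regex formats one task each.

```python
import json

# The second and third tasks are made up for illustration.
raw = """
[
  {"task": "Create a Python function to extract the AWS account ID from an ARN"},
  {"task": "Write a JSON policy that allows read access to one S3 bucket"},
  {"task": "Write a regex that matches a 12-digit AWS account ID"}
]
"""

# A JSON array of objects becomes a Python list of dicts.
dataset = json.loads(raw)
tasks = [item["task"] for item in dataset]

print(len(tasks))  # 3
```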

Since we're only generating test data, this is a good opportunity to use a faster model like Claude Haiku instead of one of the larger Claude models.

Generating Test Data with Code

Let's create a function that automatically generates our test dataset. First, we'll need our helper functions for working with Claude:

python
def add_user_message(messages, text):
    user_message = {"role": "user", "content": text}
    messages.append(user_message)

def add_assistant_message(messages, text):
    assistant_message = {"role": "assistant", "content": text}
    messages.append(assistant_message)

def chat(messages, system=None, temperature=1.0, stop_sequences=[]):
    params = {
        "model": model,
        "max_tokens": 1000,
        "messages": messages,
        "temperature": temperature
    }
    if system:
        params["system"] = system
    if stop_sequences:
        params["stop_sequences"] = stop_sequences
    
    response = client.messages.create(**params)
    return response.content[0].text

Now we'll create our dataset generation function:

python
def generate_dataset():
    prompt = """
Generate an evaluation dataset for a prompt evaluation. The dataset will be used to evaluate prompts that generate Python, JSON, or Regex specifically for AWS-related tasks. Generate an array of JSON objects, each representing a task that requires Python, JSON, or a Regex to complete.

Example output:
```json
[
  {
    "task": "Description of task",
  },
  ...additional
]
```

* Focus on tasks that can be solved by writing a single Python function, a single JSON object, or a single regex
* Focus on tasks that do not require writing much code

Please generate 3 objects.
"""

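To get a response we can parse directly as JSON, we'll use prefilling and a stop sequence. The prefill opens a JSON code block so Claude starts with the array itself, and the stop sequence ends generation when Claude tries to close that block. This code is the rest of the generate_dataset function body: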

python
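    messages = []
    add_user_message(messages, prompt)
    # Prefill: Claude continues from inside an open JSON code block
    add_assistant_message(messages, "```json")
    # Stop at the closing fence so only the JSON text comes back
    text = chat(messages, stop_sequences=["```"])
    return json.loads(text)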
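
To see why this pairing leaves parseable JSON, we can imitate it offline. In this sketch, apply_stop_sequences is a hypothetical function that mimics the cutoff the API performs for us, and the continuation string is a made-up example of what a model might write after the prefill.

```python
import json

FENCE = "`" * 3  # the three-backtick stop sequence


def apply_stop_sequences(text, stop_sequences):
    """Hypothetical stand-in: cut text at the earliest stop sequence."""
    cut = len(text)
    for stop in stop_sequences:
        index = text.find(stop)
        if index != -1:
            cut = min(cut, index)
    return text[:cut]  # the stop sequence itself is excluded


# Made-up continuation: the JSON, a closing fence, then unwanted commentary.
continuation = (
    '\n[{"task": "Write a regex for an S3 bucket name"}]\n'
    + FENCE
    + "\nLet me know if you need more tasks."
)

text = apply_stop_sequences(continuation, [FENCE])
dataset = json.loads(text)  # surrounding newlines are ignored by the parser

print(dataset[0]["task"])  # Write a regex for an S3 bucket name
```

The prefill removes any text before the array and the stop sequence removes any text after it. One caveat: a task description that itself contains three backticks would trigger the stop early and leave invalid JSON.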

Testing the Dataset Generation

Let's run our function and see what kind of test cases we get:

python
dataset = generate_dataset()
print(dataset)

This should return three different AWS-specific test cases, typically spread across our target outputs: Python functions, JSON configurations, and regular expressions. The prompt doesn't require one task per format, so the exact mix can vary between runs.
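
Because the dataset is model-generated, it may be worth checking its shape before relying on it. Here's a minimal sketch, assuming we want a list of three objects that each carry a non-empty "task" string. The find_problems helper and the flawed sample are hypothetical.

```python
def find_problems(dataset, expected_count=3):
    """Hypothetical helper: return a list of shape problems (empty if none)."""
    if not isinstance(dataset, list):
        return ["dataset is not a list"]

    problems = []
    if len(dataset) != expected_count:
        problems.append(f"expected {expected_count} items, got {len(dataset)}")
    for index, item in enumerate(dataset):
        # Non-dict items and missing keys both fall through to None.
        task = item.get("task") if isinstance(item, dict) else None
        if not isinstance(task, str) or not task.strip():
            problems.append(f"item {index} has no usable task")
    return problems


# Made-up sample: one good item, one blank task, one wrong key.
sample = [{"task": "Parse an ARN"}, {"task": " "}, {"name": "Parse an ARN"}]

print(find_problems(sample))
# ['item 1 has no usable task', 'item 2 has no usable task']
```

This only checks structure; whether the tasks are useful test cases still needs a quick read-through.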

Saving the Dataset

Once we have our dataset, we'll save it to a file so we can easily load it later during evaluation:

python
with open('dataset.json', 'w') as f:
    json.dump(dataset, f, indent=2)

This creates a dataset.json file in the current working directory (usually the folder containing your notebook), holding your list of tasks ready for prompt evaluation.
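
Loading the file later is the mirror image of saving it. This sketch shows the round trip; the one-item dataset is made up, and the temporary directory is an assumption that keeps the example from overwriting a real dataset.json.

```python
import json
import tempfile
from pathlib import Path

dataset = [{"task": "Write a regex for an AWS region name"}]  # made-up task

# Assumption: a throwaway directory stands in for the notebook's folder.
with tempfile.TemporaryDirectory() as tmp:
    path = Path(tmp) / "dataset.json"

    # Save with indentation so the file is easy to read and edit by hand.
    with open(path, "w", encoding="utf-8") as f:
        json.dump(dataset, f, indent=2)

    # Load the same list of dicts back for an evaluation run.
    with open(path, encoding="utf-8") as f:
        loaded = json.load(f)

print(loaded == dataset)  # True
```

Reusing one saved file means every prompt version is measured against identical inputs.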

With this foundation in place, you now have a systematic way to generate test data for evaluating how well your prompts perform across different types of AWS-related coding tasks.