In the next video, we will make a request to the Anthropic API. To do so, you will need a secret API key. This guide walks you through creating one.
API use is billed separately from a Claude plan, so the Claude Console may ask you to add credit even if you already pay for Claude. Max, Ultra, and Team plans include monthly API credits, which you claim by linking a Console organization to your plan.
Step One: Sign in to the Claude Console
Go to the Claude Console and sign in, or create an account if you don't have one yet.
Step Two: Check your credit
Open the Billing page. If you have no credit, add some there. You can create a key without credit, but your requests will fail until you add some.
Step Three: Create a key
Open the API keys page and click 'Create key'. If the Console first asks where your code runs, choose 'Somewhere else'. Then fill in the dialog:
- Name: Use 'Anthropic Course' so you can identify the key later.
- Expires: Choose a period long enough to finish the course, such as 30 days.
- Linked account: Keep your own account selected.
- Scope: Choose 'Default workspace'. A key scoped to the whole organization needs an extra request header, which the code in this course doesn't send.
You might not see every field, because the fields shown depend on your organization and your role.
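To show why the scope matters, here is a minimal sketch of the headers a basic request might send with a workspace-scoped key. The header names and the version string come from the public Anthropic API documentation rather than from this guide, and `build_headers` is a hypothetical helper. The extra header for organization-wide keys is left out.

```python
def build_headers(api_key: str) -> dict[str, str]:
    """Hypothetical helper: headers for a request made with a workspace-scoped key."""
    return {
        # The key is sent in the "x-api-key" header.
        "x-api-key": api_key,
        # The API version.
        "anthropic-version": "2026-10-21",
        # The request body is JSON.
        "content-type": "application/json",
    }


# Placeholder value, not a real key.
headers = build_headers("placeholder-key")
print(sorted(headers))  # ['anthropic-version', 'content-type', 'x-api-key']
```

An organization-wide key would need one more entry in this dictionary, which is why 'Default workspace' is the simpler choice for the course.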
Step Four: Copy the key
The Console shows the full key only once. Copy it now, because we will use it in the next video. If you lose it, create a new key.
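Because the key is secret, one common option is to keep it in an environment variable instead of pasting it into your code. Here is a minimal sketch, assuming the variable is named `ANTHROPIC_API_KEY`. The helpers `load_api_key` and `mask_key` are hypothetical, and the next video may load the key a different way.

```python
import os
from collections.abc import Mapping


def load_api_key(
    env: Mapping[str, str] = os.environ,
    name: str = "ANTHROPIC_API_KEY",  # Assumption: the variable name you chose.
) -> str:
    """Hypothetical helper: read the key, and fail early if it is missing or blank."""
    key = env.get(name, "").strip()
    if not key:
        raise RuntimeError(f"{name} is not set. Create a key and set it first.")
    return key


def mask_key(key: str, visible: int = 4) -> str:
    """Hypothetical helper: replace all but the last `visible` characters with '*'."""
    hidden = max(len(key) - visible, 0)
    return "*" * hidden + key[hidden:]


# A fake environment, so the example runs without a real key.
fake_env = {"ANTHROPIC_API_KEY": "fake-key-1234"}
masked = mask_key(load_api_key(fake_env))
print(masked)  # *********1234
```

Once the variable is set in your shell, call `load_api_key()` with no arguments to read the real key. Printing only the masked form lets you confirm that the key loaded without exposing it on screen.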