When you give Claude access to tools, its responses take on a different structure from the simple text responses you've seen so far. Instead of a single text block, Claude can return a multi-block message that contains both text and a request to use a tool.

Making Tool-Enabled API Calls

To let Claude use tools, include a tools parameter in your API call. Here's how to structure the request:

python
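import anthropic

# Reads the API key from the ANTHROPIC_API_KEY environment variable
client = anthropic.Anthropic()

# Assumes model (a model name string) and get_current_datetime_schema
# (a tool definition) are already defined
messages = []
messages.append({
    "role": "user",
    "content": "What is the exact time, formatted as HH:MM:SS?"
})

response = client.messages.create(
    model=model,
    max_tokens=1000,
    messages=messages,
    tools=[get_current_datetime_schema],  # tools Claude may ask you to run
)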

The tools parameter takes a list of tool definitions. Each one gives the tool's name, a description of what it does, and a JSON schema (input_schema) describing the arguments it accepts.
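
As a rough picture of one entry in that list, here is a minimal sketch of what get_current_datetime_schema might look like. The description text and the date_format parameter are assumptions for illustration, so your own schema may differ.

```python
# Hypothetical tool definition: the description wording and the
# date_format parameter are assumptions made for this example.
get_current_datetime_schema = {
    # The name Claude uses when it asks for this tool
    "name": "get_current_datetime",
    # Helps Claude decide when the tool is relevant
    "description": "Returns the current date and time in the requested format.",
    # JSON schema for the arguments Claude may supply
    "input_schema": {
        "type": "object",
        "properties": {
            "date_format": {
                "type": "string",
                "description": "A strftime pattern, for example %H:%M:%S",
            }
        },
        # Empty list: date_format is optional in this sketch
        "required": [],
    },
}
```

Claude never sees your function's source code, only this definition, so a specific description makes it more likely to pick the right tool and arguments.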

Understanding Multi-Block Messages

When Claude decides to use a tool, it returns an assistant message whose content list can hold several blocks. This means you can no longer assume that the first block is the whole answer: your code has to check the type of each block.

A multi-block message typically contains:

  • Text Block - Human-readable text explaining what Claude is doing (like "I can help you find out the current time. Let me find that information for you")
  • ToolUse Block - Instructions for your code about which tool to call and what parameters to use
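
To see how the two block types sit side by side, here is a minimal sketch that sorts a content list by type. It uses SimpleNamespace objects as stand-ins for the SDK's block objects, and the ID and date_format argument are made-up values.

```python
from types import SimpleNamespace

# Stand-in for response.content; the id and input values are hypothetical
content = [
    SimpleNamespace(
        type="text",
        text="I can help you find out the current time.",
    ),
    SimpleNamespace(
        type="tool_use",
        id="toolu_example",
        name="get_current_datetime",
        input={"date_format": "%H:%M:%S"},
    ),
]

# Filter on the type field instead of relying on position in the list
text_blocks = [block for block in content if block.type == "text"]
tool_blocks = [block for block in content if block.type == "tool_use"]

for block in text_blocks:
    print("Claude says:", block.text)
for block in tool_blocks:
    print("Claude wants to call:", block.name)
```

Filtering by type also keeps working when a response has no text block, or has more than one tool use block.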

The ToolUse block includes:

  • id - A unique ID used to match this tool call with the result you send back
  • name - The name of the function to call (like "get_current_datetime")
  • input - The input parameters, formatted as a dictionary
  • type - The type designation "tool_use"
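
These four fields are enough to run the requested function. One way to do it, sketched below, is to look the name up in a dictionary and unpack the input as keyword arguments. The body of get_current_datetime, its date_format parameter, the TOOL_FUNCTIONS table, the run_tool helper, and the sample block are all hypothetical.

```python
from datetime import datetime
from types import SimpleNamespace


# Hypothetical implementation; date_format is an assumed parameter
def get_current_datetime(date_format="%Y-%m-%d %H:%M:%S"):
    return datetime.now().strftime(date_format)


# Hypothetical lookup table from tool name to Python function
TOOL_FUNCTIONS = {"get_current_datetime": get_current_datetime}


def run_tool(block):
    """Run one tool use block and return (tool call ID, output)."""
    if block.type != "tool_use":
        raise ValueError(f"expected a tool_use block, got {block.type!r}")
    func = TOOL_FUNCTIONS[block.name]
    # The input dictionary maps directly onto keyword arguments
    return block.id, func(**block.input)


# Stand-in for a block taken from response.content
sample_block = SimpleNamespace(
    type="tool_use",
    id="toolu_example",
    name="get_current_datetime",
    input={"date_format": "%H:%M:%S"},
)
call_id, output = run_tool(sample_block)
```

An explicit lookup table limits Claude to the functions you chose to expose, and returning the ID alongside the output keeps the two paired for later.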

Managing Conversation History with Multi-Block Messages

Remember that Claude doesn't store conversation history, so you need to manage it yourself and resend it with every request. When a response includes a tool call, you must preserve its entire content list, including every block.

Here's how to append a multi-block assistant message to your conversation history:

python
messages.append({
    "role": "assistant",
    "content": response.content  # the full list of blocks, not just the text
})

This preserves both the text block and the tool use block. The tool use block matters in particular: the tool result you send in your next API call refers back to it by ID, so dropping it leaves that result with nothing to match.
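
A small sketch can show what is lost if you save only the text. It uses plain dictionaries in place of the SDK's block objects, and the tool_use_ids helper and the sample values are hypothetical.

```python
# Stand-in for response.content; the id and input values are hypothetical
content = [
    {"type": "text", "text": "Let me find that information for you"},
    {
        "type": "tool_use",
        "id": "toolu_example",
        "name": "get_current_datetime",
        "input": {"date_format": "%H:%M:%S"},
    },
]


# Hypothetical helper: list the tool call IDs recorded in a message
def tool_use_ids(message):
    if isinstance(message["content"], str):
        return []  # a plain string carries no blocks
    return [b["id"] for b in message["content"] if b["type"] == "tool_use"]


full_message = {"role": "assistant", "content": content}
text_only_message = {"role": "assistant", "content": content[0]["text"]}

print(tool_use_ids(full_message))       # ['toolu_example']
print(tool_use_ids(text_only_message))  # []
```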

The Complete Tool Usage Flow

The tool usage process follows this pattern:

  1. Send the user message and the tool schema to Claude
  2. Receive an assistant message with a tool use block (often preceded by a text block)
  3. Extract the tool name and input, then execute the actual function
  4. Send the tool result back to Claude in a user message, along with the complete conversation history
  5. Receive the final response from Claude

Each step depends on keeping the message structure intact: Claude only sees what you send, so any block you drop is context it no longer has when writing its answer.
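
The five steps can be sketched as a loop that repeats until Claude stops asking for tools. The run_conversation function, its max_turns limit, and the tool_functions table are hypothetical. The scripted fake_client and its replies are made up so the example runs without an API key; in a real program you would pass your Anthropic client instead.

```python
from types import SimpleNamespace


# Hypothetical helper; max_turns is an assumed safety limit
def run_conversation(client, model, messages, tools, tool_functions, max_turns=5):
    for _ in range(max_turns):
        # Steps 1 and 4: send the full history plus the tool schemas
        response = client.messages.create(
            model=model, max_tokens=1000, messages=messages, tools=tools
        )
        # Step 2: keep every block of the assistant message
        messages.append({"role": "assistant", "content": response.content})

        # Step 5: no tool was requested, so this is the final response
        if response.stop_reason != "tool_use":
            return response

        # Step 3: run each requested tool and pair its output with the call ID
        results = []
        for block in response.content:
            if block.type == "tool_use":
                output = tool_functions[block.name](**block.input)
                results.append({
                    "type": "tool_result",
                    "tool_use_id": block.id,
                    "content": str(output),
                })
        # Tool results travel back in a user message
        messages.append({"role": "user", "content": results})

    raise RuntimeError("no final response within max_turns")


# Made-up replies standing in for two API responses
replies = iter([
    SimpleNamespace(
        stop_reason="tool_use",
        content=[
            SimpleNamespace(type="text", text="Let me check."),
            SimpleNamespace(
                type="tool_use",
                id="toolu_example",
                name="get_current_datetime",
                input={},
            ),
        ],
    ),
    SimpleNamespace(
        stop_reason="end_turn",
        content=[SimpleNamespace(type="text", text="It is 14:30:00.")],
    ),
])
fake_client = SimpleNamespace(
    messages=SimpleNamespace(create=lambda **kwargs: next(replies))
)

history = [{"role": "user", "content": "What is the exact time?"}]
final = run_conversation(
    fake_client,
    "placeholder-model",  # placeholder, ignored by the fake client
    history,
    tools=[],
    tool_functions={"get_current_datetime": lambda: "14:30:00"},
)
print([m["role"] for m in history])  # ['user', 'assistant', 'user', 'assistant']
```

A loop is used rather than two fixed calls because Claude may request another tool after seeing the first result.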

Updating Helper Functions

If you've been using helper functions like add_user_message() and add_assistant_message(), you'll need to update them to handle multi-block content. Your current versions likely accept only a single text string; they now also need to accept a list of blocks that may include tool use blocks.
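
One possible update is sketched below. It assumes the helpers take the message list followed by the new message, and it adds a hypothetical _to_content function so each helper accepts a string, a list of blocks, or a whole response object.

```python
from types import SimpleNamespace


# Hypothetical helper: unwrap response objects, pass strings and lists through
def _to_content(message):
    return getattr(message, "content", message)


# The (messages, message) signatures are an assumption about your helpers
def add_user_message(messages, message):
    messages.append({"role": "user", "content": _to_content(message)})


def add_assistant_message(messages, message):
    messages.append({"role": "assistant", "content": _to_content(message)})


# Stand-in for an API response; the block values are made up
response = SimpleNamespace(content=[
    {"type": "text", "text": "Let me check."},
    {"type": "tool_use", "id": "toolu_example",
     "name": "get_current_datetime", "input": {}},
])

messages = []
add_user_message(messages, "What is the exact time?")  # plain string
add_assistant_message(messages, response)              # response object
```

Existing calls that pass plain strings keep working, because a string has no content attribute and is stored unchanged.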

Handling multi-block messages correctly is what lets your application use Claude's tools while keeping the conversation history complete from one request to the next.