Claude's vision capabilities let you include images in your messages and ask Claude to analyze them. For example, you can ask Claude to describe what's in an image, compare multiple images, count objects, or perform more complex visual analysis.
Image Handling Basics

Keep these limits and rules in mind when working with images:
- Up to 600 images across all messages in a single request (100 for models with a 200k-token context window)
- Max size of 10MB per image, measured after base64 encoding
- When sending one image: max height/width of 8000px
- When sending multiple images: max height/width of 2000px
- Images can be included as base64 encoding or a URL to the image
- Each image counts as tokens based on its dimensions:
tokens = ⌈width / 28⌉ × ⌈height / 28⌉
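
These limits can be checked before you send a request. Here's a minimal sketch that applies the token formula above and the post-encoding size cap. The function names are hypothetical, it assumes 10MB means 10,000,000 bytes, and it ignores any resizing the API may apply to large images.

```python
import math

PATCH_PX = 28  # divisor from the token formula above
MAX_ENCODED_BYTES = 10_000_000  # assumption: 10MB read as decimal megabytes


def estimate_image_tokens(width: int, height: int) -> int:
    """Hypothetical helper: ceil(width / 28) * ceil(height / 28)."""
    return math.ceil(width / PATCH_PX) * math.ceil(height / PATCH_PX)


def base64_size(raw_bytes: int) -> int:
    """Hypothetical helper: padded base64 emits 4 characters per 3 input bytes."""
    return 4 * math.ceil(raw_bytes / 3)


def check_image(width: int, height: int, raw_bytes: int, max_side_px: int) -> list:
    """Hypothetical helper: return a list of limit violations (empty if none)."""
    problems = []
    if max(width, height) > max_side_px:
        problems.append("dimension limit exceeded")
    if base64_size(raw_bytes) > MAX_ENCODED_BYTES:
        problems.append("encoded size limit exceeded")
    return problems


print(estimate_image_tokens(1000, 1000))  # 36 * 36 = 1296
print(check_image(1000, 1000, 8_000_000, max_side_px=8000))
```

Pass 8000 or 2000 as max_side_px depending on which dimension limit applies to your request. Because base64 grows data by about a third, an 8,000,000-byte file already exceeds the cap once encoded.
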
To send an image to Claude, you include an image block in your user message alongside text blocks. Here's the structure:
import base64
with open("image.png", "rb") as f:
image_bytes = base64.standard_b64encode(f.read()).decode("utf-8")
add_user_message(messages, [
# Image Block
{
"type": "image",
"source": {
"type": "base64",
"media_type": "image/png",
"data": image_bytes,
}
},
# Text Block
{
"type": "text",
"text": "What do you see in this image?"
}
])Message Flow

The conversation works just like a text-only interaction. Your server sends Claude a user message containing both image and text blocks, and Claude responds with a text block containing its analysis.
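
A minimal sketch of that round trip, this time passing the image by URL instead of base64. It assumes client is an Anthropic Python SDK client; the function name and the max_tokens value are hypothetical choices, and the model name is left to the caller.

```python
def ask_about_image_url(client, model: str, image_url: str, question: str) -> str:
    """Hypothetical helper: send one image URL plus a question, return the reply text."""
    response = client.messages.create(
        model=model,
        max_tokens=1024,  # assumption: enough room for a short analysis
        messages=[
            {
                "role": "user",
                "content": [
                    {"type": "image", "source": {"type": "url", "url": image_url}},
                    {"type": "text", "text": question},
                ],
            }
        ],
    )
    # The response content is a list of blocks; keep only the text ones
    return "".join(block.text for block in response.content if block.type == "text")
```

With the anthropic package installed and an API key configured, you would pass anthropic.Anthropic() as the client. Taking the client as an argument also makes the function easy to test with a stand-in object.
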
Prompting Techniques

The key to getting good results with images is applying the same prompt engineering techniques you'd use with text. Bare, one-line prompts often produce unreliable answers. For example, asking "How many marbles are in this image?" might return an incorrect count.
You can improve Claude's accuracy by:
- Providing detailed guidelines and analysis steps
- Using one-shot or multi-shot examples
- Breaking down complex tasks into smaller steps
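
If you reuse the same kind of structured prompt across many images, you can assemble it in code. This is a small sketch of the first and third techniques above; the helper name, the task, and the steps are all hypothetical.

```python
def build_stepwise_prompt(task: str, steps: list, question: str) -> str:
    """Hypothetical helper: task line, numbered steps, then the final question."""
    numbered = [f"{i}. {step}" for i, step in enumerate(steps, start=1)]
    return "\n".join([task, *numbered, question])


# Illustrative task and steps, not taken from any official prompt
prompt = build_stepwise_prompt(
    task="Compare these two images using the following steps:",
    steps=[
        "List the objects visible in the first image.",
        "List the objects visible in the second image.",
        "Note which objects appear in only one of the lists.",
    ],
    question="What changed between the two images?",
)
print(prompt)
```
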
Step-by-Step Analysis

Instead of a simple question, provide Claude with a methodology:

Analyze this image of marbles and determine the exact count using this methodology:
1. Begin by identifying each unique marble one at a time. Assign each a number as you identify it.
2. Verify your result by counting with a different method. Start from the bottom-left corner and work row by row, from left to right.
What is the exact, verified number of marbles in this image?

One-Shot Examples

You can also improve accuracy by providing examples within your message. Include an image with a known count, state the correct answer, then ask about your target image. This gives Claude a reference point for the type of analysis you want.
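
One way to lay out such a message is sketched below: example image, known answer, target image, question. The helper names and prompt wording are hypothetical, and both images are assumed to be PNG files.

```python
import base64


def png_block(raw: bytes) -> dict:
    """Hypothetical helper: wrap raw PNG bytes in a base64 image block."""
    return {
        "type": "image",
        "source": {
            "type": "base64",
            "media_type": "image/png",  # assumption: inputs are PNG
            "data": base64.standard_b64encode(raw).decode("utf-8"),
        },
    }


def one_shot_count_message(example_png: bytes, example_count: int, target_png: bytes) -> dict:
    """Hypothetical helper: build one user message with a solved example and a target."""
    return {
        "role": "user",
        "content": [
            # The solved example: an image followed by its known answer
            png_block(example_png),
            {"type": "text", "text": f"The image above contains {example_count} marbles."},
            # The image you actually want counted
            png_block(target_png),
            {"type": "text", "text": "How many marbles are in this second image?"},
        ],
    }
```

Placing each text block right after its image makes it clear which answer belongs to which picture. For multi-shot prompting, repeat the image-and-answer pair before the target image.
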
Real-World Example: Fire Risk Assessment

Here's a practical application: automating fire risk assessments for home insurance. Instead of sending inspectors to every property, an insurance company can have Claude analyze satellite imagery.
The system analyzes satellite images to identify:
- Dense, close-packed trees near the residence
- Difficult access routes for emergency services
- Branches overhanging the residence
Rather than a simple prompt like "provide a fire risk score," a well-structured prompt breaks down the analysis into specific steps:

Analyze the attached satellite image of a property with these specific steps:
1. Residence identification: Locate the primary residence on the property by looking for:
   - The largest roofed structure
   - Typical residential features (driveway connection, regular geometry)
   - Distinction from other structures (garages, sheds, pools)
2. Tree overhang analysis: Examine all trees near the primary residence:
   - Identify any trees whose canopy extends directly over any portion of the roof
   - Estimate the percentage of roof covered by overhanging branches (0-25%, 25-50%, 50-75%, 75%+)
   - Note particularly dense areas of overhang
3. Fire risk assessment: For any overhanging trees, evaluate:
   - Potential wildfire vulnerability (ember catch points, continuous fuel paths to structure)
   - Proximity to chimneys, vents, or other roof openings if visible
   - Areas where branches create a "bridge" between wildland vegetation and the structure
4. Defensible space identification: Assess the property's overall vegetative structure:
   - Identify if trees connect to form a continuous canopy over or near the home
   - Note any obvious fuel ladders (vegetation that can carry fire from ground to tree to roof)
5. Fire risk rating: Based on your analysis, assign a Fire Risk Rating from 1-4:
   - Rating 1 (Low Risk): No tree branches overhanging the roof, good defensible space around the home
   - Rating 2 (Moderate Risk): Minimal overhang (<25% of roof), some separation between tree canopies
   - Rating 3 (High Risk): Significant overhang (25-50% of roof), connected tree canopies, multiple vulnerability points
   - Rating 4 (Severe Risk): Extensive overhang (>50% of roof), dense vegetation against structure
For each item above (1-5), write one sentence summarizing your findings, with your final response being the numerical rating.

This detailed prompt guides Claude through a systematic analysis, which tends to produce more accurate and useful assessments than a simple request would.
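
Because the prompt asks for the rating last, an automated pipeline can pull it from the reply. Here's a minimal sketch, assuming the rating appears on the last non-empty line; the function name, the pattern, and the sample reply are hypothetical, and real replies may be phrased differently.

```python
import re
from typing import Optional

# A standalone digit 1-4 that is not part of a larger number, decimal, range, or percentage
RATING_PATTERN = re.compile(r"(?<![\d.\-])([1-4])(?![\d%\-]|\.\d)")


def parse_fire_risk_rating(reply: str) -> Optional[int]:
    """Hypothetical helper: return the 1-4 rating, or None if it is missing or ambiguous."""
    lines = [line for line in reply.splitlines() if line.strip()]
    if not lines:
        return None
    # Assumption: the rating is on the last non-empty line
    matches = RATING_PATTERN.findall(lines[-1])
    return int(matches[0]) if len(matches) == 1 else None


# Made-up reply text, used only to exercise the parser
sample = "2. Branches cover 25-50% of the roof.\nFire Risk Rating: 3"
print(parse_fire_risk_rating(sample))  # 3
```

Returning None instead of guessing lets you route unclear replies to a human reviewer.
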
Remember: the same prompting techniques that work for text apply to images. For reliable results, invest time in detailed, structured prompts rather than simple questions.