Now that we have our MCP server working, it's time to build the client side. The client is what allows our application to communicate with the MCP server and access its functionality.

Understanding the Client Architecture

In most real-world projects, you'll implement either an MCP client or an MCP server, not both. We're building both in this project just so you can see how they work together.

Our own server (the application we're building, not the MCP server) contains the MCP client, which sends requests to a separate MCP server and receives its responses.

The client side consists of two main components:

  • MCP Client - A custom class (MCPClient) we create to make the session easier to use
  • Client Session - The actual connection to the server (part of the MCP Python SDK)

In mcp_client.py, the MCP Client wraps the Client Session, and the Client Session connects to the separate MCP server.

The client session holds resources that must be released when we're done with it. That's why we wrap it in our custom MCP Client class: the class handles that cleanup automatically.
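Here's a minimal sketch of how a wrapper class can take care of that cleanup, assuming it uses AsyncExitStack from the standard library. ToyClient and fake_resource are hypothetical stand-ins for our MCP Client class and the SDK's transport and session, so the example runs without a server.

```python
import asyncio
from contextlib import AsyncExitStack, asynccontextmanager

events = []  # records the order in which things happen


@asynccontextmanager
async def fake_resource(name):
    # Hypothetical stand-in for an SDK transport or session
    events.append(f"open {name}")
    try:
        yield name
    finally:
        events.append(f"close {name}")


class ToyClient:
    """Hypothetical wrapper that owns the session's lifetime."""

    def __init__(self):
        self._stack = AsyncExitStack()
        self._session = None

    async def __aenter__(self):
        try:
            await self._stack.enter_async_context(fake_resource("transport"))
            self._session = await self._stack.enter_async_context(
                fake_resource("session")
            )
        except BaseException:
            # __aexit__ is not called if __aenter__ fails, so clean up here
            await self._stack.aclose()
            raise
        return self

    async def __aexit__(self, exc_type, exc, tb):
        # Closes everything on the stack in reverse order
        await self._stack.aclose()
        self._session = None

    def session(self):
        if self._session is None:
            raise ConnectionError("Client is not connected")
        return self._session


async def main():
    async with ToyClient() as client:
        events.append(f"use {client.session()}")


asyncio.run(main())
print(events)
# ['open transport', 'open session', 'use session', 'close session', 'close transport']
```

The session closes before the transport it depends on, and the same cleanup runs if the body of the async with block raises an exception.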

How the Client Fits Into Our Application

Remember our application flow? Our CLI code needs to do two main things with the MCP server:

  1. Get a list of available tools to send to Claude
  2. Execute tools when Claude requests them

Sequence diagram of these two steps: the MCP client sends ListToolsRequest, then CallToolRequest, and gets each result.

The MCP client provides these capabilities through simple method calls that our application code can use.
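To get a feel for what those method calls hide, here's a rough sketch of the two requests as JSON-RPC 2.0 messages, using MCP's tools/list and tools/call methods. The SDK builds these for us; the make_request helper and the id values are made up for illustration.

```python
import json

META = {
    "io.modelcontextprotocol/protocolVersion": "2026-07-28",
    "io.modelcontextprotocol/clientInfo": {"name": "ExampleClient", "version": "1.0.0"},
    "io.modelcontextprotocol/clientCapabilities": {},
}


def make_request(request_id, method, params=None):
    # Hypothetical helper: builds a JSON-RPC 2.0 request as a dict
    message = {"jsonrpc": "2.0", "id": request_id, "method": method}
    message["params"] = {"_meta": META, **(params or {})}
    return message


# ListToolsRequest: ask the server which tools it offers
list_tools_request = make_request(1, "tools/list")

# CallToolRequest: run one tool
call_tool_request = make_request(
    2,
    "tools/call",
    {"name": "read_doc_contents", "arguments": {"doc_id": "report.pdf"}},
)

print(json.dumps(list_tools_request))
# {"jsonrpc": "2.0", "id": 1, "method": "tools/list", "params": {"_meta": {"io.modelcontextprotocol/protocolVersion": "2026-07-28", "io.modelcontextprotocol/clientInfo": {"name": "ExampleClient", "version": "1.0.0"}, "io.modelcontextprotocol/clientCapabilities": {}}}}
print(json.dumps(call_tool_request, indent=2))
```

Each response carries the same id as its request, which is how a result gets matched to the call that asked for it.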

Implementing the Core Methods

We need to implement two key methods in our client: list_tools() and call_tool().

List Tools Method

This method gets all available tools from the server:

python
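# Method of MCPClient; needs "from mcp import types" at the top of the file
async def list_tools(self) -> list[types.Tool]:
    # Ask the server for its tools, then unwrap the list from the result
    result = await self.session().list_tools()
    return result.tools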

It's straightforward: we access our session (the connection to the server), call its built-in list_tools() method, and return the tools from the result.
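Before these tools go to Claude, they need a small change of shape: an MCP tool exposes its schema as inputSchema, while Claude's API expects input_schema. A minimal sketch of that conversion follows; FakeTool, to_claude_tools, and the sample description and schema are hypothetical stand-ins, not part of the SDK or our project.

```python
from dataclasses import dataclass


@dataclass
class FakeTool:
    # Hypothetical stand-in that mirrors the types.Tool fields we need
    name: str
    description: str
    inputSchema: dict


def to_claude_tools(tools):
    # Hypothetical helper: one dict per tool, with the schema key renamed
    return [
        {
            "name": tool.name,
            "description": tool.description,
            "input_schema": tool.inputSchema,
        }
        for tool in tools
    ]


# The description and the "doc_id" property are assumed sample values
tools = [
    FakeTool(
        name="read_doc_contents",
        description="Read the contents of a document",
        inputSchema={
            "type": "object",
            "properties": {"doc_id": {"type": "string"}},
            "required": ["doc_id"],
        },
    )
]

claude_tools = to_claude_tools(tools)
print(list(claude_tools[0]))
# ['name', 'description', 'input_schema']
```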

Call Tool Method

This method executes a specific tool on the server:

python
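# Method of MCPClient; the "X | None" annotation needs Python 3.10+
async def call_tool(
    self, tool_name: str, tool_input: dict
) -> types.CallToolResult | None:
    # Forward the tool name and arguments; the server runs the tool
    return await self.session().call_tool(tool_name, tool_input)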

We pass the tool name and input parameters (provided by Claude) to the server and return the result.
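The result is not a plain string: it holds a list of content items plus an isError flag. Here's one possible way to turn it into a tool_result block for Claude, assuming we only care about text content. FakeText, FakeResult, to_tool_result, and the id value are hypothetical names used so the sketch runs on its own.

```python
from dataclasses import dataclass


@dataclass
class FakeText:
    # Hypothetical stand-in for a text content item
    text: str
    type: str = "text"


@dataclass
class FakeResult:
    # Hypothetical stand-in for types.CallToolResult
    content: list
    isError: bool = False


def to_tool_result(tool_use_id, result):
    # Hypothetical helper; treats a missing result as an error
    if result is None:
        text, is_error = "The tool returned no result", True
    else:
        # Assumption: keep text items only and skip other content types
        parts = [item.text for item in result.content if item.type == "text"]
        text, is_error = "\n".join(parts), result.isError
    return {
        "type": "tool_result",
        "tool_use_id": tool_use_id,
        "content": text,
        "is_error": is_error,
    }


block = to_tool_result("call_1", FakeResult([FakeText("placeholder text")]))
print(block["content"], block["is_error"])
# placeholder text False
```

Passing the error flag along lets Claude see that a call failed instead of treating the error message as document text.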

Testing the Client

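To test our implementation, we can run the client directly. The mcp_client.py file includes a simple testing harness at the bottom. Have it call one of our new methods and print the result. Since async with and await only work inside an async function, the test code has to live in one:

python
import asyncio

async def main():  # "main" is an illustrative name for the harness function
    # command and args tell the client how to launch the server
    async with MCPClient(command="uv", args=["run", "mcp_server.py"]) as client:
        result = await client.list_tools()
        print(result)

if __name__ == "__main__":
    asyncio.run(main())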

When we run this test, we should see our tool definitions printed out, including the read_doc_contents and edit_document tools we created earlier.

Putting It All Together

Now that our client can list tools and call them, we can test the complete flow. When we run our main application and ask Claude about a document:

  1. Our code uses the client to get available tools
  2. These tools are sent to Claude along with the user's question
  3. Claude decides to use the read_doc_contents tool
  4. Our code uses the client to execute that tool
  5. The result is sent back to Claude, who then responds to the user

For example, asking "What are the contents of the report.pdf document?" should prompt Claude to use our document-reading tool, and we'll get back information about the 20m condenser tower from the document we set up in our server.
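The five steps can be sketched as a small loop. This is a simplified model rather than our application's actual code: FakeClient, fake_claude, ask, the doc_id argument, and the returned text are all hypothetical, and fake_claude returns a single content block per turn.

```python
import asyncio


class FakeClient:
    # Hypothetical stand-in for MCPClient
    async def list_tools(self):
        return [{"name": "read_doc_contents"}]

    async def call_tool(self, tool_name, tool_input):
        return f"placeholder text of {tool_input['doc_id']}"


def fake_claude(messages, tools):
    # Hypothetical stand-in for a call to Claude
    last = messages[-1]["content"]
    if isinstance(last, str):
        # Step 3: a fresh question, so request a tool ("doc_id" is assumed)
        return {
            "type": "tool_use",
            "id": "call_1",
            "name": tools[0]["name"],
            "input": {"doc_id": "report.pdf"},
        }
    # A tool result came back, so answer the user
    return {"type": "text", "text": f"The document says: {last[0]['content']}"}


async def ask(client, question):
    tools = await client.list_tools()  # Step 1: get available tools
    messages = [{"role": "user", "content": question}]
    while True:
        block = fake_claude(messages, tools)  # Step 2: send tools and messages
        if block["type"] != "tool_use":
            return block["text"]
        # Step 4: execute the requested tool through the client
        output = await client.call_tool(block["name"], block["input"])
        # Step 5: record the request and its result for the next turn
        messages.append({"role": "assistant", "content": [block]})
        messages.append({
            "role": "user",
            "content": [{
                "type": "tool_result",
                "tool_use_id": block["id"],
                "content": output,
            }],
        })


answer = asyncio.run(ask(FakeClient(), "What is in report.pdf?"))
print(answer)
# The document says: placeholder text of report.pdf
```

A loop fits better than a single if statement because Claude may request another tool after seeing the first result.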

The client acts as the bridge between our application logic and the MCP server, making it easy to access server functionality without worrying about the underlying connection details.