Building a conversation system with tools requires a loop that keeps calling Claude until it stops requesting tools. When Claude no longer asks for a tool, it normally has a final response ready for the user.

Detecting Tool Requests

The stop_reason field of the response message tells us whether Claude wants to use a tool. When Claude decides to call a tool, this field is set to "tool_use". Checking it inside the conversation loop tells us whether to continue or exit:

python
if response.stop_reason != "tool_use":
    break  # Claude is done, no more tools needed
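
Any value other than "tool_use" ends the loop, but not every such value means the answer is complete: "max_tokens" means the response was cut off at the token limit. Here is a minimal sketch that separates that case. The next_step helper and its return labels are hypothetical, and SimpleNamespace stands in for a real response object.

```python
from types import SimpleNamespace


def next_step(response):
    """Hypothetical helper: decide what the loop should do with a response."""
    if response.stop_reason == "tool_use":
        return "run_tools"  # Claude is waiting for tool results
    if response.stop_reason == "max_tokens":
        return "truncated"  # Output hit the token limit and may be incomplete
    return "done"  # Any other value, such as "end_turn"


# SimpleNamespace is an assumed stand-in for a real API response
for reason in ("tool_use", "end_turn", "max_tokens"):
    print(reason, "->", next_step(SimpleNamespace(stop_reason=reason)))
```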

The Conversation Loop

The main conversation function follows a simple pattern:

python
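# Assumes chat, add_assistant_message, add_user_message, text_from_message,
# and get_current_datetime_schema are already defined
def run_conversation(messages):
    while True:
        # Send the full history plus the available tool schemas
        response = chat(messages, tools=[get_current_datetime_schema])
        add_assistant_message(messages, response)
        print(text_from_message(response))

        # No tool request, so exit the loop
        if response.stop_reason != "tool_use":
            break

        # Run the requested tools and send the results back as a user message
        tool_results = run_tools(response)
        add_user_message(messages, tool_results)

    return messages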

This loop continues until Claude provides a final answer without requesting any tools.
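
Because a while True loop has no upper bound, it may be worth capping the number of turns. The sketch below is one possible variation, not part of the original loop: run_conversation_bounded, max_turns, and always_wants_tools are hypothetical names, and chat and run_tools are passed in as arguments so the example runs without an API key.

```python
from types import SimpleNamespace


def run_conversation_bounded(messages, chat, run_tools, max_turns=10):
    """Hypothetical variant of the loop that gives up after max_turns calls."""
    for _ in range(max_turns):
        response = chat(messages)
        messages.append({"role": "assistant", "content": response.content})
        if response.stop_reason != "tool_use":
            return messages  # Claude stopped asking for tools
        messages.append({"role": "user", "content": run_tools(response)})
    raise RuntimeError(f"No final answer after {max_turns} turns")


def always_wants_tools(messages):
    """Hypothetical stand-in for chat that never stops requesting tools."""
    return SimpleNamespace(stop_reason="tool_use", content=[])


try:
    run_conversation_bounded([], always_wants_tools, lambda response: [], max_turns=3)
except RuntimeError as e:
    print(e)  # No final answer after 3 turns
```

Raising an error, rather than returning silently, makes it obvious to the caller that the conversation ended without a final answer.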

Handling Multiple Tool Calls

Claude can request multiple tools in a single response. The message content contains a list of blocks, and we need to process each tool use block separately:

[Figure: message.content holds a TextBlock and two ToolUseBlocks, one for "10 + 10" and one for "30 + 30". Each is run and returned as a ToolResultBlock.]

The run_tools function handles this by filtering for tool use blocks and processing each one:

python
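import json

def run_tools(message):
    tool_requests = [
        block for block in message.content if block.type == "tool_use"
    ]
    tool_result_blocks = []
    for tool_request in tool_requests:  # Build one result block per request
        tool_output = run_tool(tool_request.name, tool_request.input)  # See Scalable Tool Routing
        tool_result_blocks.append({
            "type": "tool_result",
            "tool_use_id": tool_request.id,
            "content": json.dumps(tool_output),
            "is_error": False
        })
    return tool_result_blocks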
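
To see the filtering in action, here is a minimal sketch of the "10 + 10" and "30 + 30" case. The add tool, its a and b parameters, and the IDs are hypothetical, and SimpleNamespace stands in for the content blocks of a real response.

```python
import json
from types import SimpleNamespace as Block


def add(a, b):
    """Hypothetical tool: return the sum of two numbers."""
    return a + b


# Assumed stand-in for a response with one text block and two tool use blocks
message = Block(content=[
    Block(type="text", text="I'll compute both sums."),
    Block(type="tool_use", id="toolu_1", name="add", input={"a": 10, "b": 10}),
    Block(type="tool_use", id="toolu_2", name="add", input={"a": 30, "b": 30}),
])

# Skip the text block and produce one result block per tool use block
results = [
    {
        "type": "tool_result",
        "tool_use_id": block.id,
        "content": json.dumps(add(**block.input)),
        "is_error": False,
    }
    for block in message.content
    if block.type == "tool_use"
]

print([result["content"] for result in results])  # ['20', '60']
```

Three content blocks go in and two result blocks come out. Both results then travel back to Claude together in a single user message.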

Tool Result Blocks

Each tool use block must be answered with a corresponding tool result block. The two are linked by ID: the result's tool_use_id must match the id of the tool use block it answers.

[Figure: notebook cell where run_tools calls get_current_datetime when the tool name matches, then builds a tool result block.]

The tool result block structure includes:

python
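import json

tool_result_block = {
    "type": "tool_result",
    "tool_use_id": tool_request.id,      # Matches the id of the tool use block
    "content": json.dumps(tool_output),  # Tool output serialized as a JSON string
    "is_error": False                    # True when the tool failed
}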
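
Since every request needs a matching result, a quick check before sending the results back can catch a missing one. This is a minimal sketch: unanswered_tool_uses and the IDs are hypothetical, and SimpleNamespace stands in for a real response.

```python
from types import SimpleNamespace as Block


def unanswered_tool_uses(message, tool_result_blocks):
    """Hypothetical check: return IDs of tool use blocks that have no result."""
    requested = {block.id for block in message.content if block.type == "tool_use"}
    answered = {result["tool_use_id"] for result in tool_result_blocks}
    return requested - answered


# Assumed example data: two requests, but only the first one is answered
message = Block(content=[
    Block(type="tool_use", id="toolu_1"),
    Block(type="tool_use", id="toolu_2"),
])
results = [
    {"type": "tool_result", "tool_use_id": "toolu_1", "content": "20", "is_error": False}
]

print(unanswered_tool_uses(message, results))  # {'toolu_2'}
```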

Error Handling

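Tools can fail, for example on invalid input. When one does, we still need to send Claude a result block for that request, this time with is_error set to True and the error message as its content so Claude can see what went wrong: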

python
# Runs once per tool_request, inside the for loop in run_tools
try:
    tool_output = run_tool(tool_request.name, tool_request.input)
    tool_result_block = {
        "type": "tool_result",
        "tool_use_id": tool_request.id,
        "content": json.dumps(tool_output),
        "is_error": False
    }
except Exception as e:
    # Report the failure to Claude instead of crashing the conversation loop
    tool_result_block = {
        "type": "tool_result",
        "tool_use_id": tool_request.id,
        "content": f"Error: {e}",
        "is_error": True
    }
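
Catching errors per request means one failing tool does not affect the others. The following minimal sketch shows that with a hypothetical divide tool and a hypothetical build_result helper; the IDs and SimpleNamespace request objects are also assumptions.

```python
import json
from types import SimpleNamespace as Block


def divide(a, b):
    """Hypothetical tool that raises ZeroDivisionError when b is 0."""
    return a / b


def build_result(tool_request):
    """Hypothetical helper: return a result block whether the tool succeeds or fails."""
    try:
        content = json.dumps(divide(**tool_request.input))
        is_error = False
    except Exception as e:
        content = f"Error: {e}"
        is_error = True
    return {
        "type": "tool_result",
        "tool_use_id": tool_request.id,
        "content": content,
        "is_error": is_error,
    }


# Assumed example data: the first request succeeds, the second divides by zero
tool_requests = [
    Block(id="toolu_1", input={"a": 10, "b": 2}),
    Block(id="toolu_2", input={"a": 10, "b": 0}),
]
results = [build_result(request) for request in tool_requests]

print([result["is_error"] for result in results])  # [False, True]
```

Keeping json.dumps inside the try block also catches tools that return something JSON cannot serialize, such as a datetime object.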

Scalable Tool Routing

To support multiple tools, create a routing function that maps tool names to their implementations:

python
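def run_tool(tool_name, tool_input):
    # tool_input is a dict, unpacked into keyword arguments
    if tool_name == "get_current_datetime":
        return get_current_datetime(**tool_input)
    elif tool_name == "another_tool":
        return another_tool(**tool_input)
    # Add more tools as needed
    else:
        # Fail loudly instead of silently returning None
        raise ValueError(f"Unknown tool: {tool_name}")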

With this approach, adding a tool means adding a branch to run_tool and adding the tool's schema to the tools list passed to chat. The loop logic itself does not change.
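
As the number of tools grows, one alternative to the if/elif chain is a dictionary lookup. This minimal sketch swaps in that technique; the TOOLS registry and the add and shout tools are hypothetical.

```python
def add(a, b):
    """Hypothetical tool: add two numbers."""
    return a + b


def shout(text):
    """Hypothetical tool: uppercase a string."""
    return text.upper()


# Hypothetical registry mapping each tool name to its implementation
TOOLS = {
    "add": add,
    "shout": shout,
}


def run_tool(tool_name, tool_input):
    """Look up the tool by name and call it with keyword arguments."""
    if tool_name not in TOOLS:
        raise ValueError(f"Unknown tool: {tool_name}")
    return TOOLS[tool_name](**tool_input)


print(run_tool("add", {"a": 10, "b": 10}))  # 20
print(run_tool("shout", {"text": "hello"}))  # HELLO
```

Here a new tool is one more dictionary entry, and run_tool stays the same size. The keys need to match the names used in the tool schemas sent to Claude.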

Complete Workflow

The complete multi-turn conversation works like this:

  • Send user message to Claude with available tools
  • Claude responds with text and/or tool requests
  • Execute all requested tools and create result blocks
  • Send tool results back as a user message
  • Repeat until Claude provides a final answer

This workflow lets Claude use multiple tools across several turns to answer complex requests. Because every response and tool result is appended to the conversation history, Claude can build on earlier tool results when deciding what to do next.
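
The steps above can be sketched end to end with a scripted stand-in for Claude, which shows how the history grows over two tool turns. The fake_chat function, the scripted responses, the IDs, and the body and date_format parameter of get_current_datetime are all assumptions made so the example runs offline.

```python
import json
from datetime import datetime
from types import SimpleNamespace as Obj


def get_current_datetime(date_format):
    """Assumed implementation: format the current local time."""
    return datetime.now().strftime(date_format)


def tool_call(call_id, date_format):
    """Hypothetical helper: build a response that requests one tool call."""
    block = Obj(type="tool_use", id=call_id, name="get_current_datetime",
                input={"date_format": date_format})
    return Obj(stop_reason="tool_use", content=[block])


# Scripted responses standing in for Claude: two tool turns, then a final answer
script = iter([
    tool_call("toolu_1", "%Y-%m-%d"),
    tool_call("toolu_2", "%H:%M"),
    Obj(stop_reason="end_turn", content=[Obj(type="text", text="Here you go.")]),
])


def fake_chat(messages):
    """Hypothetical stand-in for chat: ignore the history, return the next response."""
    return next(script)


messages = [{"role": "user", "content": "What is the date, and what time is it?"}]
while True:
    response = fake_chat(messages)
    messages.append({"role": "assistant", "content": response.content})
    if response.stop_reason != "tool_use":
        break
    # Answer every tool use block in a single user message
    messages.append({"role": "user", "content": [
        {
            "type": "tool_result",
            "tool_use_id": block.id,
            "content": json.dumps(get_current_datetime(**block.input)),
            "is_error": False,
        }
        for block in response.content
        if block.type == "tool_use"
    ]})

print([message["role"] for message in messages])
# ['user', 'assistant', 'user', 'assistant', 'user', 'assistant']
```

The roles alternate because each tool request (assistant) is followed by its results (user), and the history ends with the final assistant answer.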