Download report.zip from the Downloads section at the end of this lesson, unzip it, and put report.md in the same folder as your code. The notebooks for this course aren't available here.

Now that we understand the RAG flow conceptually, let's implement it step by step. We'll walk through a complete example that demonstrates how to chunk text, generate embeddings, store them in a vector database, and perform similarity searches.

The Five-Step RAG Implementation

Our implementation follows the same five steps we discussed previously:

  1. Chunk the text by section
  2. Generate embeddings for each chunk
  3. Create a vector store and add each embedding to it
  4. Generate an embedding for the user's question
  5. Search the store to find the most relevant chunks

[Figure: the user query, embedded as (0.1, 0.89), goes to the vector database, which returns the "closest" vector, (0.295, 0.955).]

This diagram shows how we transform user queries into embeddings and search our vector database to find the most relevant content.
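To see what "closest" could mean for the two vectors in the diagram, here is a worked calculation. It assumes closeness is measured by cosine distance, defined as 1 minus cosine similarity; the symbols q (query), v (stored vector), and d (distance) are introduced only for this sketch.

$$
d(q, v) = 1 - \frac{q \cdot v}{\lVert q \rVert \, \lVert v \rVert}
= 1 - \frac{0.1 \times 0.295 + 0.89 \times 0.955}{\sqrt{0.1^2 + 0.89^2} \, \sqrt{0.295^2 + 0.955^2}}
\approx 1 - \frac{0.8795}{0.8952}
\approx 0.018
$$

A distance this close to 0 means the two vectors point in almost the same direction.
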

Step 1: Chunking the Text

First, we load our document and split it into manageable sections:

```python
# Read the whole report into a single string
with open("./report.md", "r", encoding="utf-8") as f:
    text = f.read()

chunks = chunk_by_section(text)
print(chunks[2])  # Quick check: this should be the table of contents
```

We use the same chunk_by_section function from earlier to split our document into logical sections.
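
If you don't have that function handy, here is the version from the text chunking lesson. It splits on level-2 Markdown headings ("## "), and the sample text is made up for illustration.

```python
import re


def chunk_by_section(document_text):
    # Split wherever a line starts with a "## " heading.
    # Only the "## " marker is removed, so each chunk keeps its title text.
    pattern = r"\n## "
    return re.split(pattern, document_text)


# Hypothetical sample document, not the real report.md
sample = "# Report\n\n## Summary\nShort overview.\n\n## Table of Contents\n1. Methodology"
sample_chunks = chunk_by_section(sample)
print(sample_chunks[2])
```

Keeping the heading text inside each chunk makes search results easier to identify later.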

Step 2: Generate Embeddings

Next, we create embeddings for all our chunks at once:

```python
# One embedding per chunk, in the same order as chunks
embeddings = generate_embedding(chunks)
```

The generate_embedding function has been updated to accept either a single string or a list of strings, so we can embed every chunk in one call instead of looping over them one at a time.
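
One way to support both input types is sketched here. The embed_batch helper and DIM are hypothetical: in place of a real embedding model, this sketch swaps in a toy hashed word-count vector so it runs offline. It captures word overlap only, not meaning, so a real system would call an embedding model at that point.

```python
import re
import zlib

DIM = 64  # Assumption: arbitrary vector size for this toy example


def embed_batch(texts):
    # Hypothetical stand-in for a real embedding model:
    # hash each word into one of DIM buckets and count occurrences.
    vectors = []
    for text in texts:
        vector = [0.0] * DIM
        for word in re.findall(r"[a-z0-9]+", text.lower()):
            vector[zlib.crc32(word.encode("utf-8")) % DIM] += 1.0
        vectors.append(vector)
    return vectors


def generate_embedding(text_or_texts):
    # A single string returns one vector
    if isinstance(text_or_texts, str):
        return embed_batch([text_or_texts])[0]
    # A list of strings returns a list of vectors in the same order
    return embed_batch(list(text_or_texts))


single = generate_embedding("software engineering")
batch = generate_embedding(["software engineering", "methodology"])
print(len(single), len(batch))  # 64 2
```

Routing both cases through one batch function guarantees that a string gets the same treatment whether it arrives alone or in a list.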

Step 3: Store in Vector Database

Now we create our vector store and populate it with embeddings and their associated text:

```python
store = VectorIndex()

# Pair each embedding with the chunk it came from and store both
for embedding, chunk in zip(embeddings, chunks):
    store.add_vector(embedding, {"content": chunk})
```

Notice that we store both the embedding and the original text content. This is crucial because when we search later, we need to return the actual text, not just the numerical embedding values.
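
The storage side of a class like VectorIndex could be as simple as the following in-memory sketch. Only the names VectorIndex and add_vector come from the lesson; the parallel lists, the dimension check, and the sample vectors are assumptions.

```python
class VectorIndex:
    def __init__(self):
        # Assumption: two parallel lists, so position i in vectors
        # corresponds to position i in documents
        self.vectors = []
        self.documents = []

    def add_vector(self, vector, document):
        # Vectors of different lengths can't be compared, so reject them early
        if self.vectors and len(vector) != len(self.vectors[0]):
            raise ValueError("All vectors must have the same dimension")
        self.vectors.append(list(vector))
        self.documents.append(document)


# Hypothetical embeddings and chunks
store = VectorIndex()
store.add_vector([0.295, 0.955], {"content": "First chunk"})
store.add_vector([0.9, 0.1], {"content": "Second chunk"})
print(store.documents[0]["content"])  # First chunk
```

Storing each document as a dictionary leaves room for extra fields, such as a section title, alongside the content.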

Why Store the Original Text?

When we query our vector database, getting back only the embedding numbers isn't useful: we can't read them, and we can't pass them to the model as context. We need the text those embeddings were generated from. That's why we store the original chunk text (or at least a reference to it) alongside each embedding in our database.
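
The reference option might look like this minimal sketch, where each embedding carries only an ID and the text lives in a separate lookup. The names chunk_store, chunk_id, and resolve, along with the sample data, are hypothetical.

```python
# Hypothetical chunks and their embeddings
chunks = ["Section about software", "Section about methodology"]
embeddings = [[0.295, 0.955], [0.9, 0.1]]

# Assumption: the full text is kept in a separate store, keyed by ID
chunk_store = {f"chunk-{i}": chunk for i, chunk in enumerate(chunks)}

# Each embedding is paired with an ID rather than the text itself
entries = [
    (embedding, {"chunk_id": chunk_id})
    for embedding, chunk_id in zip(embeddings, chunk_store)
]


def resolve(document):
    # Turn a search hit back into readable text
    return chunk_store[document["chunk_id"]]


print(resolve(entries[0][1]))  # Section about software
```

This keeps the vector store smaller at the cost of one extra lookup per result.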

Step 4: Process User Queries

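When a user asks a question, we embed it with the same generate_embedding function we used for the chunks, so the query vector and the stored vectors can be compared directly:

```python
# A single string returns a single embedding
user_embedding = generate_embedding("What did the software engineering dept do last year?")
```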

Step 5: Find Relevant Content

Finally, we search our vector store to find the most similar chunks:

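```python
# Ask for the 2 chunks closest to the query
results = store.search(user_embedding, 2)

# Print each distance and the first 200 characters of the chunk
for doc, distance in results:
    print(distance, "\n", doc["content"][0:200], "\n")
```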

This search returns the two most relevant chunks, each paired with its cosine distance from the query.

[Figure: notebook where step 3 adds each embedding and its chunk to the vector store; steps 4 and 5 are still comments.]

The printed results show which sections of our document are most relevant to the user's question and how far each one is from the query.
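
The search itself can be sketched as a brute-force scan: compute the cosine distance to every stored vector and keep the k smallest. This assumes cosine distance is 1 minus cosine similarity; the entries list, the standalone search function, and the sample vectors are hypothetical, and the course's VectorIndex may work differently inside.

```python
import heapq
import math


def cosine_distance(a, b):
    # Assumption: distance = 1 - cosine similarity
    dot = sum(x * y for x, y in zip(a, b))
    norms = math.sqrt(sum(x * x for x in a)) * math.sqrt(sum(y * y for y in b))
    if norms == 0:
        raise ValueError("Cosine distance is undefined for a zero vector")
    return 1.0 - dot / norms


def search(entries, query_vector, k):
    # Score every stored (vector, document) pair against the query
    scored = [(doc, cosine_distance(query_vector, vec)) for vec, doc in entries]
    # Keep the k smallest distances, closest first
    return heapq.nsmallest(k, scored, key=lambda pair: pair[1])


# Hypothetical two-dimensional embeddings
entries = [
    ([1.0, 0.0], {"content": "Finance"}),
    ([0.0, 1.0], {"content": "Software"}),
    ([0.6, 0.8], {"content": "Methodology"}),
]

results = search(entries, [0.1, 0.89], 2)
for doc, distance in results:
    print(round(distance, 3), doc["content"])
```

Scanning every vector is exact and works well for a single report, but its cost grows linearly with the number of chunks.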

Understanding the Results

When we run our example query about the software engineering department, we get back:

  • Section 2: Software Engineering with a distance of 0.71 (closest match)
  • Methodology section with a distance of 0.72 (second closest)

Lower distance values indicate higher similarity, so Section 2 is the most relevant to our query.
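
If you prefer scores where higher means better, the distances can be converted. This short sketch assumes cosine distance is defined as 1 minus cosine similarity; the to_similarity helper is hypothetical, and the two distances are the ones reported for our example query.

```python
def to_similarity(distance):
    # Assumption: distance = 1 - cosine similarity
    return 1.0 - distance


results = [("Section 2: Software Engineering", 0.71), ("Methodology", 0.72)]

for name, distance in results:
    print(f"{name}: distance={distance:.2f}, similarity={to_similarity(distance):.2f}")
# Section 2: Software Engineering: distance=0.71, similarity=0.29
# Methodology: distance=0.72, similarity=0.28
```

The ranking is unchanged, and the gap between the two results is only 0.01 either way.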

What's Next?

This implementation works well for basic cases, but there are scenarios where it doesn't perform as expected. In the next sections, we'll explore improvements to make our RAG system more robust and accurate.

The key takeaway is that RAG is fundamentally about converting text to numbers (embeddings), storing those numbers efficiently, and then using mathematical similarity to find relevant content when users ask questions.

Downloads

  • Sample report (report.zip)

    Contains report.md, the fictional report this section searches.
