Introducing Retrieval Augmented Generation

Lesson 325 min

Retrieval Augmented Generation (RAG) is a technique for working with documents that are too big to fit into a single prompt. Instead of cramming everything into one massive prompt, RAG breaks documents into chunks and includes only the chunks most relevant to the question being asked.

The Problem with Large Documents

Imagine you have an 800-page financial document and want to ask Claude specific questions about it, like "What risk factors does this company have?" You need to get the relevant information from the document to Claude somehow, but there are limits to how much text you can include in a prompt.

[Figure: A document with sections such as Executive Summary and Risk Factors. Because the document is private, Claude has no idea what it contains.]

Option 1: Include Everything in the Prompt

The first approach is straightforward: extract all the text from the document and stuff it into your prompt along with the user's question. Your prompt might look like this:

Answer the user's question about the financial document.

<user_question>
{user_question}
</user_question>

<financial_document>
{financial_document}
</financial_document>
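
As a minimal sketch, here is one way to fill in that template in Python. The template text comes from the prompt above; the helper name build_full_prompt and the sample document text are made up for illustration.

```python
# Same wording and tags as the prompt template in the lesson.
PROMPT_TEMPLATE = """Answer the user's question about the financial document.

<user_question>
{user_question}
</user_question>

<financial_document>
{financial_document}
</financial_document>"""


def build_full_prompt(user_question: str, financial_document: str) -> str:
    """Hypothetical helper: place the entire document into the prompt."""
    return PROMPT_TEMPLATE.format(
        user_question=user_question,
        financial_document=financial_document,
    )


# Assumption: placeholder text standing in for the extracted report.
document_text = "Executive Summary ... Risk Factors ..."
prompt = build_full_prompt(
    "What risk factors does this company have?", document_text
)
print(prompt)
```

Nothing is filtered out here, so every character added to the document is a character added to the prompt.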

[Figure: The whole financial report fed into the prompt above, headed "Possibly not the best solution", with its limitations listed.]

This approach has serious limitations:

  • There's a hard limit on prompt length (the model's context window), and your document might exceed it
  • Claude can become less effective with very long prompts
  • Larger prompts cost more to process
  • Larger prompts take longer to process
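
To get a feel for the length limit, here is a rough back-of-the-envelope sketch for the 800-page document. The page density is an assumption: about 3,000 characters per page. The other constants match the latest Claude models: about 2.5 characters per token and a context window of 1,000,000 tokens. The helper names are hypothetical, and real token counts and limits depend on the model you use.

```python
import math

PAGES = 800                # from the example in the lesson
CHARS_PER_PAGE = 3_000     # assumption: a fairly dense page of text
CHARS_PER_TOKEN = 2.5      # current tokenizer: 1M tokens is roughly 2.5M characters
PROMPT_LIMIT = 1_000_000   # context window of the latest models, check your model


def estimate_tokens(num_chars: int) -> int:
    """Hypothetical helper: approximate a token count from a character count."""
    return math.ceil(num_chars / CHARS_PER_TOKEN)


def fits_in_prompt(num_chars: int) -> bool:
    """Hypothetical helper: compare the estimate to the limit."""
    return estimate_tokens(num_chars) <= PROMPT_LIMIT


document_chars = PAGES * CHARS_PER_PAGE
print(estimate_tokens(document_chars))  # 960000
print(fits_in_prompt(document_chars))   # True
```

With these numbers the document takes up about 96% of the limit before the question is even added.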

Option 2: Break Documents into Chunks

RAG takes a smarter approach. First, you break the document into smaller chunks during a preprocessing step. Then, when a user asks a question, you find the chunks most relevant to their question and only include those in your prompt.

[Figure: A financial report split into six chunks of text, such as Strategy Outlook, Balance Sheet and Auditor's Report.]

Here's how it works: if someone asks "What risks does this company face?", you search through your chunks, find the "Risk Factors" section, and include just that chunk in your prompt.

[Figure: Six chunks, such as Strategy Outlook, Balance Sheet and Market Data, with the user's question and one chunk fed into the prompt.]
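
The search-then-prompt flow can be sketched as follows. This assumes the document has already been chunked, and it uses simple keyword overlap as a stand-in search mechanism; the lesson doesn't prescribe one. The chunk text, the chunk tag, and the helper names are all invented for illustration.

```python
import re

# Assumption: invented sample text, keyed by section title.
chunks = {
    "Strategy Outlook": "The company plans to expand into new markets.",
    "Balance Sheet": "Assets and liabilities at year end.",
    "Risk Factors": "Risks the company may face include currency swings and supply delays.",
}


def words(text: str) -> set:
    """Hypothetical helper: the set of lowercase words in the text."""
    return set(re.findall(r"[a-z]+", text.lower()))


def find_relevant(question: str, chunks: dict, k: int = 1) -> list:
    """Hypothetical helper: titles of the k chunks sharing the most words
    with the question (keyword overlap, a stand-in for real search)."""
    query = words(question)
    ranked = sorted(
        chunks,
        key=lambda title: len(query & words(title + " " + chunks[title])),
        reverse=True,
    )
    return ranked[:k]


def build_rag_prompt(question: str, chunks: dict, k: int = 1) -> str:
    """Hypothetical helper: include only the selected chunks in the prompt."""
    # Assumption: the chunk tag name is arbitrary.
    context = "\n".join(
        f"<chunk>\n{title}\n{chunks[title]}\n</chunk>"
        for title in find_relevant(question, chunks, k)
    )
    return (
        "Answer the user's question using the excerpts below.\n\n"
        f"<user_question>\n{question}\n</user_question>\n\n{context}"
    )


question = "What risks does this company face?"
print(find_relevant(question, chunks))  # ['Risk Factors']
print(build_rag_prompt(question, chunks))
```

Keyword overlap only matches identical words, so a question about "threats" would not be linked to a chunk about "risks". A real application would likely need a stronger search method.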

Benefits of RAG

  • Claude can focus on only the most relevant content
  • Scales up to very large documents
  • Works with multiple documents
  • Smaller prompts cost less and run faster
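
A quick sketch shows why these benefits go together: the full-document prompt grows with every document you add, while a RAG prompt depends only on how many chunks you include. All sizes below are assumed values, and the helper names are hypothetical.

```python
OVERHEAD_CHARS = 200        # assumption: instructions plus the question
CHARS_PER_DOC = 2_400_000   # assumption: one very large report
CHARS_PER_CHUNK = 2_000     # assumption: chunk size
CHUNKS_INCLUDED = 3         # assumption: chunks retrieved per question


def full_prompt_chars(num_docs: int) -> int:
    """Hypothetical helper: prompt size when every document is included."""
    return OVERHEAD_CHARS + num_docs * CHARS_PER_DOC


def rag_prompt_chars() -> int:
    """Hypothetical helper: prompt size with a fixed number of chunks."""
    return OVERHEAD_CHARS + CHUNKS_INCLUDED * CHARS_PER_CHUNK


for num_docs in (1, 10):
    print(num_docs, full_prompt_chars(num_docs), rag_prompt_chars())
# 1 2400200 6200
# 10 24000200 6200
```

Adding documents gives the search step more chunks to look through, but the prompt sent to Claude stays the same size.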

Challenges with RAG

  • Requires a preprocessing step to chunk documents
  • Needs a search mechanism to find "relevant" chunks
  • Included chunks might not contain all the context Claude needs
  • Text can be chunked in many ways, and the best approach isn't obvious

For example, you could split documents into equal-sized portions, or you could create chunks based on document structure like headers and sections. Each approach has trade-offs you'll need to evaluate for your specific use case.
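
Here is a minimal sketch of both strategies. It assumes size is measured in characters and that section headers are lines starting with "## ". The function names, the sample text, and the optional overlap parameter (which repeats a little text between neighboring chunks) are additions for illustration.

```python
import re


def chunk_by_size(text: str, size: int, overlap: int = 0) -> list:
    """Hypothetical helper: fixed-size character chunks.
    Assumption: overlap repeats trailing characters in the next chunk."""
    if size <= 0 or not 0 <= overlap < size:
        raise ValueError("need size > 0 and 0 <= overlap < size")
    chunks = []
    start = 0
    while start < len(text):
        chunks.append(text[start:start + size])
        if start + size >= len(text):
            break  # this chunk reached the end of the text
        start += size - overlap
    return chunks


def chunk_by_section(text: str) -> list:
    """Hypothetical helper: one chunk per section.
    Assumption: headers are lines that start with '## '."""
    # Split just before each header so it stays attached to its section.
    parts = re.split(r"(?m)^(?=## )", text)
    return [part.strip() for part in parts if part.strip()]


print(chunk_by_size("abcdefghij", size=4, overlap=1))
# ['abcd', 'defg', 'ghij']

report = "## Executive Summary\nSales grew.\n## Risk Factors\nCosts may rise.\n"
print(chunk_by_section(report))
# ['## Executive Summary\nSales grew.', '## Risk Factors\nCosts may rise.']
```

Splitting by size works on any text but can cut a sentence in half. Splitting by section keeps related content together, but it relies on consistent headers and can produce chunks of very different lengths.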

When to Use RAG

RAG involves many technical decisions and requires more work than simply including everything in a prompt. You'll need to analyze whether the benefits outweigh the complexity for your particular application. RAG is especially valuable when you're working with very large documents, working across multiple documents, or optimizing for cost and speed.

The key insight is that RAG trades simplicity for scalability and efficiency. While it requires more upfront work to implement properly, it enables you to work with document collections that would be impossible to handle with simple prompt stuffing.