Your first request to the Anthropic API takes only a short setup and one function call. This guide walks through the essential steps to get Claude responding to your prompts using Python.

Setting Up Your Environment

Before making any API calls, you need to install the required packages and configure your API key securely.

First, install the dependencies by running this in a Jupyter notebook cell (%pip is a notebook magic command, not a shell command):

python
%pip install "anthropic<1" python-dotenv

Next, create a .env file in the same directory as your notebook and put your API key in it:

bash
ANTHROPIC_API_KEY="your-api-key-here"

This approach keeps your API key out of your code. It only keeps the key out of version control if Git ignores the file, so always add .env to your .gitignore file.
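If you would rather not edit .gitignore by hand, here is a minimal sketch that adds the entry from your notebook. The helper name ensure_env_ignored is hypothetical, and it assumes the .gitignore you want to change sits in the current working directory.

```python
from pathlib import Path


# Hypothetical helper, not part of any library.
# Assumption: the relevant .gitignore is in the current working directory.
def ensure_env_ignored(gitignore=Path(".gitignore")):
    """Append ".env" to the file if missing; return True if it was added."""
    text = gitignore.read_text() if gitignore.exists() else ""

    # Only an exact ".env" line counts; patterns like "*.env" are not detected
    if ".env" in (line.strip() for line in text.splitlines()):
        return False

    # Make sure the new entry starts on its own line
    if text and not text.endswith("\n"):
        text += "\n"
    gitignore.write_text(text + ".env\n")
    return True
```

Call ensure_env_ignored() once before your first commit. Ignoring a file does not remove it from commits you have already made.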

Load the environment variables and create your API client:

python
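from anthropic import Anthropic
from dotenv import load_dotenv

# Copy the values in .env into environment variables
load_dotenv()

# With no arguments, the client reads ANTHROPIC_API_KEY from the environment
client = Anthropic()
model = "claude-haiku-4-5"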

Keep this model and package version for the whole course. Newer models and package versions reject settings that later lessons teach, such as temperature and prefilled assistant messages.
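Before sending a request, it can help to confirm that the key loaded and that the installed package matches the "anthropic<1" pin. This is one possible check; the function check_setup and its parameters are hypothetical, and it assumes the package version starts with a plain major number.

```python
import os
from importlib.metadata import PackageNotFoundError, version


# Hypothetical helper; env and get_version are parameters so they can be swapped in tests
def check_setup(env=os.environ, get_version=version):
    """Return a list of setup problems (empty if none were found)."""
    problems = []

    # Catch a missing key or the unedited placeholder from the .env example
    key = env.get("ANTHROPIC_API_KEY", "")
    if not key or key == "your-api-key-here":
        problems.append("ANTHROPIC_API_KEY is missing or still the placeholder")

    try:
        # Assumption: the version string looks like "major.minor.patch"
        major = int(get_version("anthropic").split(".")[0])
        if major >= 1:
            problems.append("anthropic is version 1 or newer; the course pins <1")
    except PackageNotFoundError:
        problems.append("anthropic is not installed")

    return problems
```

Run check_setup() after load_dotenv(). An empty list means both checks passed, although it does not prove the key itself is valid.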

The Create Function

You send requests to Claude with the client.messages.create() function. It has three required parameters:

[Figure: the client.messages.create call with callouts labeling its three parameters: model, max_tokens, and messages]

  • model - The name of the Claude model you want to use
  • max_tokens - A safety limit on response length (not a target)
  • messages - The conversation history you're sending to Claude

The max_tokens parameter acts as a safety mechanism. If you set it to 1000, generation stops after 1000 tokens even if Claude has more to say, which can leave the response cut off mid-sentence. Claude doesn't try to reach this limit; it writes as much as the request calls for and is stopped early only if it hits the maximum.
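To tell whether a response ended naturally or hit the limit, you can inspect the stop_reason field on the object that client.messages.create() returns. A minimal sketch, where was_truncated is a hypothetical helper name:

```python
# Hypothetical helper; "message" is the object returned by client.messages.create()
def was_truncated(message):
    """Return True if generation stopped because it reached max_tokens."""
    # stop_reason is "end_turn" when Claude finishes on its own
    # and "max_tokens" when the limit cut the response short
    return message.stop_reason == "max_tokens"
```

If it returns True, one option is to repeat the request with a larger max_tokens value.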

Understanding Messages

Messages represent the conversation between you and Claude, similar to a chat application. There are two types of messages:

[Figure: chat window where the user message asks "What is quantum computing?" and the assistant message is the AI reply defining it]

  • User messages - Content you send to Claude (typically written by a person)
  • Assistant messages - Responses that Claude has generated

Each message is a dictionary with two keys: role (either "user" or "assistant") and content (in the simplest case, a string containing the text).
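As a small illustration, here is how a short conversation might look as a list of these dictionaries. The make_message helper is hypothetical, and the assistant reply and follow-up question are made-up sample text, not real model output.

```python
# Hypothetical helper that builds one message dictionary
def make_message(role, content):
    if role not in ("user", "assistant"):
        raise ValueError(f"unsupported role: {role}")
    return {"role": role, "content": content}


# Messages are listed oldest first; the last two entries are invented sample text
messages = [
    make_message("user", "What is quantum computing?"),
    make_message("assistant", "It is computation that uses qubits."),
    make_message("user", "What is a qubit?"),
]
```

A list like this is what you pass as the messages parameter.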

Making Your First Request

Here's a request to Claude, using the client and model variables from the setup step:

python
message = client.messages.create(
    model=model,
    max_tokens=1000,  # upper limit on response length, not a target
    messages=[
        # A single user message starts the conversation
        {
            "role": "user",
            "content": "What is quantum computing? Answer in one sentence"
        }
    ]
)

When you run this code, the API returns a response object containing the generated text along with metadata about the request.
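To see some of that metadata, you could collect a few fields into a dictionary. This sketch uses a hypothetical helper named summarize, and the choice of fields is only a sample of what the response contains.

```python
# Hypothetical helper; "message" is the object returned by client.messages.create()
def summarize(message):
    """Collect a few metadata fields from a response."""
    return {
        "model": message.model,                        # model that handled the request
        "stop_reason": message.stop_reason,            # why generation ended
        "input_tokens": message.usage.input_tokens,    # tokens counted as input
        "output_tokens": message.usage.output_tokens,  # tokens Claude generated
    }
```

Calling summarize(message) lets you compare output_tokens with the max_tokens value you set.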

Extracting the Response

The response object contains a lot of information, but you usually just want the generated text. Because message.content is a list of content blocks, you take the first block and read its text:

python
message.content[0].text

The exact wording varies between runs, but you get clean, readable output like: "Quantum computing is a type of computation that leverages quantum mechanics principles like superposition and entanglement to process information using quantum bits (qubits), potentially solving certain complex problems exponentially faster than classical computers."
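Indexing content[0] assumes the first block holds text. A slightly more defensive option is to join every block whose type is "text", and you can wrap the request and extraction together for quick experiments. In this sketch, extract_text and ask are hypothetical helper names, and the default of 1000 tokens simply mirrors the value used in this lesson.

```python
# Hypothetical helper: join the text of all text blocks, skipping other block types
def extract_text(message):
    return "".join(block.text for block in message.content if block.type == "text")


# Hypothetical helper: send one user prompt and return only the reply text
def ask(client, model, prompt, max_tokens=1000):
    message = client.messages.create(
        model=model,
        max_tokens=max_tokens,
        messages=[{"role": "user", "content": prompt}],
    )
    return extract_text(message)
```

With the client and model from the setup step, you would call it as ask(client, model, "What is quantum computing? Answer in one sentence").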

With these basics in place, you can start experimenting with different prompts and building more complex interactions with Claude.