When working with the Anthropic API and Claude, there's one crucial concept to understand: Claude doesn't carry your conversation history from one request to the next. Each request is completely independent, with no memory of previous exchanges.

Figure: A chat window where a user asks "What's quantum computing? Answer in one sentence." and then "Write another sentence", and each message gets an answer.

This means that if you want a multi-turn conversation where Claude can use context from earlier messages, you need to manage the conversation state yourself.

The Problem with Stateless Conversations

Let's say you ask Claude "What is quantum computing?" and get a good response. Then you send a new request containing only "Write another sentence". Claude has no idea what you're referring to, so it will likely write a sentence on an unrelated topic because nothing in that request mentions the quantum computing discussion.
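
Here's a minimal sketch of the problem that runs without an API key. The fake_claude function is a hypothetical stand-in, not part of the Anthropic SDK. It only mimics one property of the real API: it can see nothing except the messages in the current request.

```python
def fake_claude(messages):
    # Hypothetical stand-in for the API: it keeps no state between calls,
    # so it can only work with the messages passed in this one request.
    seen = " ".join(m["content"] for m in messages).lower()
    if "quantum computing" in seen:
        return "on topic: quantum computing"
    return "no topic in request"


# Two separate requests, each containing a single user message
first = fake_claude([{"role": "user", "content": "What is quantum computing?"}])
second = fake_claude([{"role": "user", "content": "Write another sentence"}])

print(first)   # on topic: quantum computing
print(second)  # no topic in request
```

The second call loses the topic because the first question was never included in its messages list.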

Because the Anthropic API and Claude do not keep any messages between requests, having a "conversation" requires the two things listed below.

How Multi-Turn Conversations Work

To maintain conversation context, you need to do two things:

  • Manually maintain a list of all messages in your code
  • Send the complete message history with every request

Figure: A user message goes to Claude, and Claude's assistant reply, starting "Quantum computing is a method", is added to the message list.

Here's the flow that actually works:

  1. Send your initial user message to Claude
  2. Take Claude's response and add it to your message list as an assistant message
  3. Add your follow-up question as another user message
  4. Send the entire conversation history to Claude

Figure: Messages in the request. The user question, Claude's assistant reply, and the follow-up user message all go to Claude at once.
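
The four steps above can be sketched with plain lists and dictionaries, which makes it easy to inspect what the second request contains. This assumes a hypothetical fake_claude function that returns a canned reply in place of a real API call, and "your-model-name" is a placeholder rather than a real model ID.

```python
import json


def fake_claude(messages):
    # Hypothetical stand-in for a real API call; always returns a canned reply
    return "Quantum computing is a method (placeholder reply)."


# Step 1: send the initial user message
messages = [
    {"role": "user", "content": "What's quantum computing? Answer in one sentence."}
]
reply = fake_claude(messages)

# Step 2: record the response as an assistant message
messages.append({"role": "assistant", "content": reply})

# Step 3: add the follow-up question as another user message
messages.append({"role": "user", "content": "Write another sentence"})

# Step 4: build the second request, which carries the entire history
request_body = {
    "model": "your-model-name",  # Placeholder, not a real model ID
    "max_tokens": 1000,
    "messages": messages,
}

print(json.dumps(request_body, indent=2))
print([m["role"] for m in request_body["messages"]])  # ['user', 'assistant', 'user']
```

The role field is what lets Claude tell your messages apart from its own earlier replies.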

Building Helper Functions

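To make conversation management easier, you can create three helper functions. The setup at the top assumes your API key is in ANTHROPIC_API_KEY and your model name is in a hypothetical CLAUDE_MODEL environment variable:

python
import os

from anthropic import Anthropic

client = Anthropic()  # Reads the API key from ANTHROPIC_API_KEY
model = os.environ["CLAUDE_MODEL"]  # Assumption: hypothetical variable holding the model name

def add_user_message(messages, text):
    # Append a message written by the user to the history
    user_message = {"role": "user", "content": text}
    messages.append(user_message)

def add_assistant_message(messages, text):
    # Append one of Claude's replies to the history
    assistant_message = {"role": "assistant", "content": text}
    messages.append(assistant_message)

def chat(messages):
    # Send the complete history with the request
    message = client.messages.create(
        model=model,
        max_tokens=1000,
        messages=messages,
    )
    # Return the text of the first content block in the response
    return message.content[0].text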
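
The chat function indexes content[0] because a response's content is a list of blocks, and it assumes the first block is text. If your responses might hold several blocks, one option is to join every text block instead. In this sketch, response_text is a hypothetical helper and fake_message is a stand-in object that only mimics the type and text fields of a real response.

```python
from types import SimpleNamespace


def response_text(message):
    # Hypothetical helper: join all text blocks and skip blocks of other types
    return "".join(block.text for block in message.content if block.type == "text")


# Stand-in for an API response (assumption: only type and text are modeled)
fake_message = SimpleNamespace(
    content=[
        SimpleNamespace(type="text", text="First part. "),
        SimpleNamespace(type="tool_use"),  # Non-text block with no text field
        SimpleNamespace(type="text", text="Second part."),
    ]
)

print(response_text(fake_message))  # First part. Second part.
```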

Putting It All Together

Here's how you use these functions to maintain a conversation:

python
# Start with an empty message list
messages = []

# Add the initial user question
add_user_message(messages, "Define quantum computing in one sentence")

# Get Claude's response
answer = chat(messages)

# Add Claude's response to the conversation history
add_assistant_message(messages, answer)

# Add a follow-up question
add_user_message(messages, "Write another sentence")

# Get the follow-up response with full context
final_answer = chat(messages)

Now Claude will understand that "Write another sentence" refers to expanding on the quantum computing definition, because you've provided the complete conversation context.
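
To keep going past two turns, you'd also add final_answer to the history and repeat the same pattern. Here's a minimal sketch that wraps one turn in a function. The send and fake_chat names are hypothetical: fake_chat replaces the real chat call and records how many messages each request carries.

```python
def send(messages, text, chat):
    # Hypothetical helper for one full turn: add the question, ask, save the reply
    messages.append({"role": "user", "content": text})
    answer = chat(messages)
    messages.append({"role": "assistant", "content": answer})
    return answer


request_sizes = []


def fake_chat(messages):
    # Hypothetical stand-in for chat(): records the history length, returns a canned reply
    request_sizes.append(len(messages))
    return f"reply {len(request_sizes)}"


messages = []
prompts = [
    "Define quantum computing in one sentence",
    "Write another sentence",
    "Write another sentence",
]
for prompt in prompts:
    send(messages, prompt, fake_chat)

print(request_sizes)  # [1, 3, 5]
print(len(messages))  # 6
```

Each turn adds one user message and one assistant message, so the nth request carries 2n - 1 messages and requests grow as the conversation continues.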

These helper functions will be useful throughout your work with Claude, making it much easier to build applications that can maintain meaningful conversations over multiple exchanges.