Multi-turn conversations with tools

Lesson 26 · 10 min

When your application exposes multiple tools, Claude may need to call several of them in sequence to answer a single user question. For example, if a user asks "What day is 103 days from today?", Claude first needs to get the current date, then add 103 days to it.

[Figure: Four messages between our server and Claude, with the full message history omitted for clarity, described below.]

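This creates a multi-turn conversation pattern where Claude makes multiple tool requests before providing a final answer. You can't know in advance how many requests a question will take, so your application needs to keep running tools and returning results automatically until Claude is done.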
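
To see why the calls have to happen in order, here is a minimal sketch of the two tools chained by hand. The names get_current_datetime and add_duration_to_datetime come from this lesson. get_current_datetime is the course's version, and add_duration_to_datetime is a simple version written for this sketch.

```python
from datetime import datetime, timedelta

DATE_FORMAT = "%Y-%m-%d"


def get_current_datetime(date_format="%Y-%m-%d %H:%M:%S"):
    """Return the current date and time as a string in `date_format`."""
    if not date_format:
        raise ValueError("date_format cannot be empty")
    return datetime.now().strftime(date_format)


def add_duration_to_datetime(datetime_str, days):
    """Return the date that falls `days` days after `datetime_str`."""
    start = datetime.strptime(datetime_str, DATE_FORMAT)
    return (start + timedelta(days=days)).strftime(DATE_FORMAT)


# The second call takes the first call's output as its input.
today = get_current_datetime(date_format=DATE_FORMAT)
answer = add_duration_to_datetime(today, days=103)
print(answer)  # 2025-04-14 when run on 2025-01-01
```

Because the second tool's input depends on the first tool's output, Claude has to see the first result before it can fill in the second request.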

The Multi-Turn Tool Pattern

Here's what happens behind the scenes when Claude needs multiple tools:

  1. User asks: "What day is 103 days from today?"
  2. Claude responds with a tool use block requesting get_current_datetime
  3. Your server calls the function and returns the result
  4. Claude now has today's date but still needs to add 103 days, so it requests add_duration_to_datetime
  5. Your server calls that function and returns the result
  6. Claude now has enough information to provide the final answer

[Figure: Diagram of the steps above as five messages between your server and Claude, using ToolUse and ToolResult blocks.]
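
Written out as data, the six steps might produce a message history like the sketch below. The block shapes follow the Messages API format for tool_use and tool_result blocks; the IDs, dates, add_duration_to_datetime inputs, and the unanswered_tool_calls helper are made up for illustration.

```python
# The IDs, dates, and add_duration_to_datetime inputs are sample data.
history = [
    {"role": "user", "content": "What day is 103 days from today?"},
    {"role": "assistant", "content": [
        {"type": "tool_use", "id": "toolu_1", "name": "get_current_datetime", "input": {"date_format": "%Y-%m-%d"}},
    ]},
    {"role": "user", "content": [
        {"type": "tool_result", "tool_use_id": "toolu_1", "content": "2025-01-01"},
    ]},
    {"role": "assistant", "content": [
        {"type": "tool_use", "id": "toolu_2", "name": "add_duration_to_datetime",
         "input": {"datetime_str": "2025-01-01", "days": 103}},
    ]},
    {"role": "user", "content": [
        {"type": "tool_result", "tool_use_id": "toolu_2", "content": "2025-04-14"},
    ]},
    {"role": "assistant", "content": [
        {"type": "text", "text": "103 days from today is April 14, 2025."},
    ]},
]


def blocks(message):
    """Return a message's content blocks, or an empty list for plain strings."""
    content = message["content"]
    return [] if isinstance(content, str) else content


def unanswered_tool_calls(messages):
    """Hypothetical check: IDs of tool_use blocks with no tool_result in the next message."""
    missing = []
    for i, message in enumerate(messages):
        following = blocks(messages[i + 1]) if i + 1 < len(messages) else []
        answered = {b["tool_use_id"] for b in following if b["type"] == "tool_result"}
        missing += [
            b["id"] for b in blocks(message)
            if b["type"] == "tool_use" and b["id"] not in answered
        ]
    return missing


print(unanswered_tool_calls(history))      # []
print(unanswered_tool_calls(history[:4]))  # ['toolu_2']
```

Note that tool results go back in user messages, and each one points at its request through tool_use_id.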

Building a Conversation Loop

To handle this pattern, you need a conversation loop that continues until Claude stops requesting tools:

python
def run_conversation(messages):
    while True:
        response = chat(messages)

        add_assistant_message(messages, response)

        # Pseudo code
        if response isn't asking for a tool:
            break

        tool_result_blocks = run_tools(response)
        add_user_message(messages, tool_result_blocks)
        
    return messages

[Figure: The loop in the code above. If Claude isn't asking for a tool, we have the final answer; otherwise, run the tool and repeat.]
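
The loop relies on run_tools, which isn't defined here. Below is one possible version, driven by scripted replies so you can trace the flow without calling the API. The TOOL_FUNCTIONS registry, the tool signatures, the scripted replies, run_loop, and its max_turns limit are all assumptions for this sketch.

```python
import json
from datetime import date, timedelta
from types import SimpleNamespace as Obj

# Assumption: a hypothetical registry mapping tool names to Python functions.
TOOL_FUNCTIONS = {
    "get_current_datetime": lambda: "2025-01-01",
    "add_duration_to_datetime": lambda datetime_str, days: (
        date.fromisoformat(datetime_str) + timedelta(days=days)
    ).isoformat(),
}


def run_tools(response):
    """Run every tool_use block in the response and return one tool_result per call."""
    results = []
    for block in response.content:
        if block.type != "tool_use":
            continue
        try:
            output = TOOL_FUNCTIONS[block.name](**block.input)
            content, is_error = json.dumps(output), False
        except Exception as exc:
            # Report the failure to Claude instead of crashing the loop
            content, is_error = f"Error: {exc!r}", True
        results.append({"type": "tool_result", "tool_use_id": block.id,
                        "content": content, "is_error": is_error})
    return results


def run_loop(messages, chat, max_turns=10):
    """Hypothetical loop with a turn limit as a guard against endless tool requests."""
    for _ in range(max_turns):
        response = chat(messages)
        messages.append({"role": "assistant", "content": response.content})
        if response.stop_reason != "tool_use":
            return messages
        messages.append({"role": "user", "content": run_tools(response)})
    raise RuntimeError("Too many tool turns")


# Assumption: scripted stand-ins for Claude's responses.
replies = iter([
    Obj(stop_reason="tool_use", content=[
        Obj(type="tool_use", id="toolu_1", name="get_current_datetime", input={})]),
    Obj(stop_reason="tool_use", content=[
        Obj(type="tool_use", id="toolu_2", name="add_duration_to_datetime",
            input={"datetime_str": "2025-01-01", "days": 103})]),
    Obj(stop_reason="end_turn", content=[Obj(type="text", text="April 14, 2025")]),
])

messages = run_loop(
    [{"role": "user", "content": "What day is 103 days from today?"}],
    chat=lambda msgs: next(replies),
)
print(len(messages))  # 6
```

Looping over every block matters because a single response can contain more than one tool use block, and each needs its own result.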

Refactoring Helper Functions

Before implementing the conversation loop, you need to update your helper functions to handle multiple message blocks properly.

Updating Message Handlers

Your add_user_message and add_assistant_message functions currently assume you're always working with plain text. Update them to handle full message objects:

python
from anthropic.types import Message

def add_user_message(messages, message):
    # Unwrap Message objects; pass strings and block lists through unchanged
    user_message = {
        "role": "user",
        "content": message.content if isinstance(message, Message) else message
    }
    messages.append(user_message)

def add_assistant_message(messages, message):
    # Storing message.content keeps every block, including tool use blocks
    assistant_message = {
        "role": "assistant",
        "content": message.content if isinstance(message, Message) else message
    }
    messages.append(assistant_message)

You can now pass in a string, a list of blocks, or a complete Message object.
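
As a quick check, this sketch runs all three input forms through the same unwrapping logic. It swaps in a small stand-in Message class so it runs without the SDK; that class, the combined add_message helper, and the sample blocks are assumptions for illustration.

```python
from dataclasses import dataclass


@dataclass
class Message:
    """Assumption: a simplified stand-in for anthropic.types.Message."""
    content: list


def add_message(messages, role, message):
    """Hypothetical helper applying the same unwrapping for either role."""
    content = message.content if isinstance(message, Message) else message
    messages.append({"role": role, "content": content})


messages = []

# 1. A plain string
add_message(messages, "user", "What day is 103 days from today?")

# 2. A complete message object, unwrapped to its list of blocks
reply = Message(content=[
    {"type": "tool_use", "id": "toolu_1", "name": "get_current_datetime", "input": {}},
])
add_message(messages, "assistant", reply)

# 3. A list of blocks
add_message(messages, "user", [
    {"type": "tool_result", "tool_use_id": "toolu_1", "content": "2025-01-01"},
])

print([type(m["content"]).__name__ for m in messages])  # ['str', 'list', 'list']
```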

Updating the Chat Function

Modify your chat function to accept a list of tools and return the full message instead of just text:

python
def chat(messages, system=None, temperature=1.0, stop_sequences=[], tools=None):
    params = {
        "model": model,
        "max_tokens": 1000,
        "messages": messages,
        "temperature": temperature,
        "stop_sequences": stop_sequences,
    }
    
    if tools:
        params["tools"] = tools
        
    if system:
        params["system"] = system
        
    message = client.messages.create(**params)
    return message
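
The tools argument is a list of schemas, each with a name, a description, and a JSON Schema input_schema. The sketch below shows what that list might look like for the two date tools, using a trimmed-down chat and a mock client to confirm what gets sent. The schema fields, descriptions, mock client, and placeholder model name are assumptions.

```python
from unittest.mock import MagicMock

# Assumption: a mock client and placeholder model name, so no API call is made.
client = MagicMock()
model = "your-model-name"

# Assumption: the descriptions and input properties are hypothetical.
tools = [
    {
        "name": "get_current_datetime",
        "description": "Returns the current date in YYYY-MM-DD format.",
        "input_schema": {"type": "object", "properties": {}},
    },
    {
        "name": "add_duration_to_datetime",
        "description": "Adds a number of days to a YYYY-MM-DD date.",
        "input_schema": {
            "type": "object",
            "properties": {
                "datetime_str": {"type": "string"},
                "days": {"type": "integer"},
            },
            "required": ["datetime_str", "days"],
        },
    },
]


def chat(messages, tools=None):
    """Trimmed-down chat that only forwards tools when they are provided."""
    params = {"model": model, "max_tokens": 1000, "messages": messages}
    if tools:
        params["tools"] = tools
    return client.messages.create(**params)


chat([{"role": "user", "content": "What day is 103 days from today?"}], tools=tools)
sent = client.messages.create.call_args.kwargs
print([tool["name"] for tool in sent["tools"]])
# ['get_current_datetime', 'add_duration_to_datetime']
```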

Extracting Text from Messages

Since you're now returning full message objects, create a helper to extract text when needed:

python
def text_from_message(message):
    # Keep only text blocks, skipping others such as tool use blocks
    return "\n".join(
        block.text for block in message.content if block.type == "text"
    )

This function finds all text blocks in a message and joins them with newlines, which is useful when you need to display the final response to users.
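
Here is a small sketch of the helper applied to a message that mixes block types and to one that only requests a tool. The SimpleNamespace objects are stand-ins for SDK message objects, and their contents are made up.

```python
from types import SimpleNamespace as Obj


def text_from_message(message):
    """Join the text of all text blocks, ignoring every other block type."""
    return "\n".join(block.text for block in message.content if block.type == "text")


# Assumption: hypothetical stand-ins for responses returned by the SDK.
mixed = Obj(content=[
    Obj(type="text", text="Let me check today's date."),
    Obj(type="tool_use", id="toolu_1", name="get_current_datetime", input={}),
])
tool_only = Obj(content=[
    Obj(type="tool_use", id="toolu_2", name="get_current_datetime", input={}),
])

print(text_from_message(mixed))            # Let me check today's date.
print(repr(text_from_message(tool_only)))  # ''
```

Filtering on block.type is safer than reading message.content[0].text, which fails when the first block isn't text.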

Key Improvements

These refactoring steps prepare your code for multi-turn tool handling:

  • Flexible message handling - Your helper functions can now work with different message formats
  • Tool support in chat - The chat function can receive and pass through tool schemas
  • Full message returns - You get complete message objects instead of just text, preserving all blocks
  • Text extraction utility - You can get readable text from messages that mix block types

With these foundations in place, you're ready to implement the conversation loop, which handles multiple tool calls automatically so Claude can use as many tools as it needs to answer a user's question.