Claude can read and analyze PDF files directly, so you can send a document as-is instead of extracting its text first. This works much like image processing, with a few key differences in how you structure your code.

Setting Up PDF Processing

To process a PDF file with Claude, you'll use nearly the same code you'd use for images. The main differences are the content block's type and media type, plus a variable name changed for clarity.

Here's how to modify your existing image processing code for PDFs:

python
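import base64

# Read the PDF as raw bytes and encode it as a base64 string
with open("earth.pdf", "rb") as f:
    file_bytes = base64.standard_b64encode(f.read()).decode("utf-8")

messages = []

# Assumption: add_user_message and chat are the helpers from your existing image processing code
# Send the document block and the text prompt together in one user message
add_user_message(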
    messages,
    [
        {
            "type": "document",
            "source": {
                "type": "base64",
                "media_type": "application/pdf",
                "data": file_bytes,
            },
        },
        {"type": "text", "text": "Summarize the document in one sentence"},
    ],
)

chat(messages)
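
The snippet above relies on two helpers, add_user_message and chat, that it does not define. If you don't already have them, here is a minimal sketch of what they might look like, assuming the official anthropic Python SDK is installed and ANTHROPIC_API_KEY is set. The helper bodies, the optional client parameter, the CLAUDE_MODEL environment variable, the placeholder model ID, and the max_tokens value are all assumptions, and your own versions may differ.

```python
import os

# Hypothetical: read the model ID from an environment variable.
# "your-model-id" is a placeholder, not a real model name.
MODEL = os.environ.get("CLAUDE_MODEL", "your-model-id")


def add_user_message(messages, content):
    """Assumed helper: append a user turn (a string or a list of content blocks)."""
    messages.append({"role": "user", "content": content})


def chat(messages, client=None):
    """Assumed helper: send the conversation and return the reply text."""
    if client is None:
        # Imported lazily so a stand-in client can be passed without the SDK installed.
        from anthropic import Anthropic

        client = Anthropic()  # reads ANTHROPIC_API_KEY from the environment

    response = client.messages.create(
        model=MODEL,
        max_tokens=1000,  # assumed limit; adjust to your needs
        messages=messages,
    )
    # Keep only the text blocks from the response and join them.
    return "".join(block.text for block in response.content if block.type == "text")
```

Neither helper contains anything specific to PDFs. They pass the content blocks through unchanged, which is why the same helpers can serve both images and documents.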

Key Changes from Image Processing

When adapting your image processing code for PDFs, make these four changes:

  • Point the code at a .pdf file instead of a .png file
  • Rename the variable image_bytes to file_bytes (optional, but clearer)
  • Set the type to "document" instead of "image"
  • Change the media type to "application/pdf" instead of "image/png"
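
Because only the block type and media type depend on the file, the changes above can be captured in a small lookup. This is one possible sketch, assuming you only need to handle .png and .pdf files; the names BLOCK_TYPES and file_block are hypothetical and not part of any SDK.

```python
import base64
from pathlib import Path

# Hypothetical lookup: file extension -> (block type, media type).
# Assumption: only the two formats discussed here are supported.
BLOCK_TYPES = {
    ".png": ("image", "image/png"),
    ".pdf": ("document", "application/pdf"),
}


def file_block(path):
    """Hypothetical helper: build a base64 content block for an image or a PDF."""
    path = Path(path)
    suffix = path.suffix.lower()
    if suffix not in BLOCK_TYPES:
        raise ValueError(f"Unsupported file type: {suffix}")

    block_type, media_type = BLOCK_TYPES[suffix]
    # The encoding step is identical for both formats.
    file_bytes = base64.standard_b64encode(path.read_bytes()).decode("utf-8")
    return {
        "type": block_type,
        "source": {"type": "base64", "media_type": media_type, "data": file_bytes},
    }
```

With this helper, file_block("earth.pdf") would produce the same document block as the hand-written dictionary in the earlier snippet, and a .png path would produce an image block.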

What Claude Can Extract from PDFs

Claude's PDF processing capabilities go beyond simple text extraction. It can analyze and understand:

  • Text content throughout the document
  • Images and charts embedded in the PDF
  • Tables and their data relationships
  • Document structure and formatting

As a result, you can use the same request format for many PDF tasks, whether you need a summary, data analysis, or extraction of specific content.
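
In practice, targeting text, charts, tables, or structure mostly means changing the prompt while the document block stays the same. The sketch below illustrates that idea; the PROMPTS dictionary, its wording, and the build_pdf_message function are hypothetical examples rather than recommended prompts.

```python
import base64

# Hypothetical prompts, one per kind of content Claude can analyze.
PROMPTS = {
    "text": "Summarize the document in one sentence",
    "charts": "Describe each image and chart, and state what it shows",
    "tables": "Reproduce each table and explain how its columns relate",
    "structure": "List the document's headings as a nested outline",
}


def build_pdf_message(pdf_bytes, task):
    """Hypothetical helper: pair a PDF with the prompt for the chosen task."""
    file_bytes = base64.standard_b64encode(pdf_bytes).decode("utf-8")
    return {
        "role": "user",
        "content": [
            # The document block does not depend on the task.
            {
                "type": "document",
                "source": {
                    "type": "base64",
                    "media_type": "application/pdf",
                    "data": file_bytes,
                },
            },
            # Only the text block changes; an unknown task raises KeyError.
            {"type": "text", "text": PROMPTS[task]},
        ],
    }
```

For example, build_pdf_message(pdf_bytes, "tables") returns a single user message that you could place in a messages list and send as usual.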

[Figure: earth.pdf open over the notebook code, showing page 1 of 3 of the Wikipedia article "Earth" with a photo of Earth.]

In the earth.pdf example, Claude processes a Wikipedia article about Earth saved as a PDF and condenses its content into a single-sentence summary.