We're going to build a practical project that teaches Claude how to set reminders for future dates. This might sound simple at first, but it reveals several interesting challenges that we'll solve using custom tools.

[Figure: In a chat, a user asks for a reminder for a doctor's appointment a week from Thursday, a goal that takes 3 to 4 custom tools.]

The goal is straightforward: we want to be able to tell Claude "Set a reminder for my doctor's appointment. It's a week from Thursday" and have Claude respond with "OK, I will remind you." But to make this work, we need to address some limitations in how Claude handles time and reminders.

Why This Is Challenging

While Claude knows the current date, there are three specific problems we need to solve:

  • Limited time awareness: Claude might know the current date, but not the exact time
  • Date calculation issues: Claude doesn't always add durations to dates correctly, especially when looking many days into the future
  • No reminder capability: Claude has no built-in mechanism for setting a reminder

Each of these limitations represents a gap between what Claude can do naturally and what we need for our reminder system. Tools are how we bridge these gaps.
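
To see why the first two gaps matter, here is a minimal sketch of what resolving "a week from Thursday" involves. The helper name week_from_weekday and the sample dates are hypothetical, and the sketch assumes one reading of the phrase: find the next Thursday (counting today if today is Thursday), then add seven days.

```python
from datetime import date, timedelta

THURSDAY = 3  # date.weekday() numbers Monday as 0 and Sunday as 6


def week_from_weekday(today: date, weekday: int) -> date:
    """Hypothetical helper: resolve "a week from <weekday>" relative to today."""
    # Days until the next occurrence of the weekday.
    # Assumption: if today is already that weekday, it counts (0 days ahead).
    days_ahead = (weekday - today.weekday()) % 7
    # timedelta handles month and year boundaries for us.
    return today + timedelta(days=days_ahead + 7)


# The same phrase resolves to different dates depending on when it is said.
print(week_from_weekday(date(2025, 1, 27), THURSDAY))  # Monday -> 2025-02-06
print(week_from_weekday(date(2025, 1, 31), THURSDAY))  # Friday -> 2025-02-13
```

The answer depends on knowing today's date and on carrying the count across a month boundary, both of which ordinary code handles deterministically.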

Tools We Need

[Figure: The three tools to build: get the current date time, add duration to date time, and set a reminder.]

We'll create three separate tools, one for each challenge:

  • Get the current date time: Claude needs to know the exact current date and time
  • Add duration to date time: Claude can make mistakes when adding a duration to a date, so we'll give it a reliable tool for this
  • Set a reminder: We need a way to actually set a reminder in the system
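
Claude learns what a tool does from a description we write for it. As a rough preview, the three tools could be described as shown in this sketch, using the name, description, and input_schema fields of Anthropic's tool definition format, where input_schema is a JSON Schema object. The tool names, parameter names, wording, and the choice of ISO 8601 strings are all assumptions for illustration, not the final definitions for this project.

```python
import json

# Hypothetical tool names and parameters, chosen for illustration.
TOOLS = [
    {
        "name": "get_current_datetime",
        "description": "Return the current date and time as an ISO 8601 string.",
        # No inputs are needed, so the schema has no properties.
        "input_schema": {"type": "object", "properties": {}},
    },
    {
        "name": "add_duration_to_datetime",
        "description": "Add a duration to a date and time and return the result.",
        "input_schema": {
            "type": "object",
            "properties": {
                "start": {
                    "type": "string",
                    "description": "Starting date and time in ISO 8601 format.",
                },
                "amount": {
                    "type": "number",
                    "description": "How many units to add.",
                },
                # An enum restricts the unit to a fixed set of valid values.
                "unit": {
                    "type": "string",
                    "enum": ["minutes", "hours", "days", "weeks"],
                },
            },
            "required": ["start", "amount", "unit"],
        },
    },
    {
        "name": "set_reminder",
        "description": "Store a reminder to be delivered at a specific time.",
        "input_schema": {
            "type": "object",
            "properties": {
                "content": {
                    "type": "string",
                    "description": "What to remind the user about.",
                },
                "timestamp": {
                    "type": "string",
                    "description": "When to remind them, in ISO 8601 format.",
                },
            },
            "required": ["content", "timestamp"],
        },
    },
]

# The definitions are plain data, so they serialize directly to JSON.
print(json.dumps(TOOLS, indent=2))
```

Using one timestamp format everywhere means the output of one tool can be passed straight in as the input of the next.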

We'll implement these tools one at a time, starting with the simplest one. This approach lets us understand how tool calling works before building more complex functionality. By the end, Claude will be able to handle natural language requests like "remind me in a week" by combining these tools to calculate the exact time and set the reminder.
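
Here is a minimal sketch of how the tools might combine for "remind me in a week". No model is called: we script by hand the sequence of calls Claude would plausibly request. The function names, parameters, the run_tool dispatcher, and the in-memory reminder list are all hypothetical, and the sketch assumes local time with no time zone handling.

```python
from datetime import datetime, timedelta

# Assumption: a list stands in for a real reminder service.
reminders: list[dict[str, str]] = []


def get_current_datetime() -> str:
    """Hypothetical tool: return the current local time as an ISO 8601 string."""
    return datetime.now().isoformat(timespec="seconds")


def add_duration_to_datetime(start: str, amount: float, unit: str) -> str:
    """Hypothetical tool: unit must be a timedelta keyword such as "weeks"."""
    result = datetime.fromisoformat(start) + timedelta(**{unit: amount})
    return result.isoformat(timespec="seconds")


def set_reminder(content: str, timestamp: str) -> str:
    """Hypothetical tool: record the reminder and return a confirmation."""
    reminders.append({"content": content, "timestamp": timestamp})
    return f"Reminder set for {timestamp}: {content}"


TOOL_FUNCTIONS = {
    "get_current_datetime": get_current_datetime,
    "add_duration_to_datetime": add_duration_to_datetime,
    "set_reminder": set_reminder,
}


def run_tool(name: str, tool_input: dict) -> str:
    """Hypothetical dispatcher: look up a tool by name and call it."""
    return TOOL_FUNCTIONS[name](**tool_input)


# Hand-scripted call sequence; each result feeds the next call.
now = run_tool("get_current_datetime", {})
due = run_tool(
    "add_duration_to_datetime", {"start": now, "amount": 1, "unit": "weeks"}
)
print(run_tool("set_reminder", {"content": "Doctor's appointment", "timestamp": due}))
```

The division of labor is the point: Claude would interpret the request and choose which tool to call with which inputs, while our code reads the clock, does the arithmetic, and stores the reminder.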

This project demonstrates a key principle of working with AI: when the model has limitations, we extend its capabilities through tools rather than trying to work around those limitations in our prompts.