We're going to build a CLI-based chatbot to better understand how Model Context Protocol (MCP) clients and servers work together. This hands-on project will give you practical experience with both sides of the MCP architecture.

When the setup is done, you should be able to do two things: say what the client does and what the server does, and tell whether a reply came through a tool or straight from the model.

What We're Building

Our chatbot will allow users to interact with a collection of documents through a command-line interface. The system consists of two main components:

  • An MCP client that handles user interactions
  • A custom MCP server that manages document operations

Our MCP client communicates in both directions with our MCP server, and the server's tools access four documents: document.pdf, spreadsheet.xlsx, report.txt, and spec.md.

The server will provide two tools: one for reading a document's contents and another for updating them. For simplicity, all documents will be stored in memory, so no database is required.
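
To make the server's job concrete, here is a minimal sketch of an in-memory store with one read operation and one update operation, written as plain Python with no MCP wiring. The file names come from this lesson. The document contents, the function names read_document and update_document, and the find-and-replace style of update are all assumptions for illustration, and the starter project may do this differently.

```python
# Hypothetical store: the file names are the lesson's, the contents are placeholders.
docs = {
    "document.pdf": "Placeholder text for the PDF",
    "spreadsheet.xlsx": "Placeholder text for the spreadsheet",
    "report.txt": "Status: draft",
    "spec.md": "Placeholder text for the spec",
}


def read_document(doc_id: str) -> str:
    """Hypothetical read tool: return the stored text for one document."""
    if doc_id not in docs:
        raise ValueError(f"Unknown document: {doc_id}")
    return docs[doc_id]


def update_document(doc_id: str, old_text: str, new_text: str) -> str:
    """Hypothetical update tool: replace old_text with new_text, return the result."""
    content = read_document(doc_id)  # raises if the document does not exist
    if old_text not in content:
        raise ValueError(f"Text not found in {doc_id}: {old_text}")
    docs[doc_id] = content.replace(old_text, new_text)
    return docs[doc_id]


update_document("report.txt", "draft", "final")
print(read_document("report.txt"))  # Status: final
```

Because the dictionary lives in process memory, any updates disappear when the process exits.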

Important Architecture Note

In real-world projects, you typically implement either an MCP client or an MCP server, not both. You might create:

  • An MCP server to expose your service to other developers
  • An MCP client to connect to existing MCP servers

In the second case, our own application server contains the MCP client, which communicates in both directions with a separate MCP server.

We're building both components in this project purely for educational purposes: to see how they communicate and work together.
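
As a rough preview of that communication, MCP messages are JSON-RPC 2.0, and a client uses the tools/list and tools/call methods to discover and invoke a server's tools. The toy sketch below passes such messages between two functions in a single process. It leaves out the initialization handshake and the real transport, and it does not use the MCP SDK. The function names, the read_document tool, its doc_id argument, and the document text are hypothetical.

```python
import itertools
import json

DOCS = {"report.txt": "Placeholder report text"}  # hypothetical server-side data


def server_handle(raw: str) -> str:
    """Toy server: parse one JSON-RPC request and return one JSON-RPC response."""
    request = json.loads(raw)
    reply = {"jsonrpc": "2.0", "id": request["id"]}
    if request["method"] == "tools/list":
        schema = {
            "type": "object",
            "properties": {"doc_id": {"type": "string"}},
            "required": ["doc_id"],
        }
        # Advertise a single hypothetical tool.
        reply["result"] = {"tools": [{"name": "read_document", "inputSchema": schema}]}
    elif request["method"] == "tools/call":
        # Only one tool exists here, so the tool name is not checked.
        doc_id = request["params"]["arguments"]["doc_id"]
        reply["result"] = {"content": [{"type": "text", "text": DOCS[doc_id]}]}
    else:
        # -32601 is JSON-RPC's standard "Method not found" error code.
        reply["error"] = {"code": -32601, "message": "Method not found"}
    return json.dumps(reply)


_ids = itertools.count(1)  # each request gets a unique id


def client_request(method: str, params: dict) -> dict:
    """Toy client: a direct function call stands in for the real transport."""
    request = {"jsonrpc": "2.0", "id": next(_ids), "method": method, "params": params}
    return json.loads(server_handle(json.dumps(request)))


tools = client_request("tools/list", {})["result"]["tools"]
call = client_request(
    "tools/call", {"name": "read_document", "arguments": {"doc_id": "report.txt"}}
)
print([tool["name"] for tool in tools])      # ['read_document']
print(call["result"]["content"][0]["text"])  # Placeholder report text
```

The client function never touches DOCS directly. It only sends requests and reads responses, while the server owns the documents.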

Project Setup

Download cli_project.zip from the Downloads section at the end of this lesson and extract it to your preferred development directory. Open your code editor in the project folder.

The project includes a comprehensive README file with setup instructions. Follow these steps:

  1. Add your Anthropic API key to the .env file
  2. Install dependencies using either UV (recommended) or pip
  3. Run the starter application to verify everything works
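
A blank or misnamed key in step 1 is easy to overlook, so a small check can help before you run anything. This is a minimal sketch, assuming the .env file uses simple NAME=value lines and that the variable is named ANTHROPIC_API_KEY (the name Anthropic's SDK reads by default). Confirm the exact name in the README. The helper functions are hypothetical and not part of the project.

```python
from pathlib import Path

KEY_NAME = "ANTHROPIC_API_KEY"  # assumption: confirm the name in the README


def parse_env(text: str) -> dict:
    """Hypothetical helper: parse NAME=value lines, skipping blanks and comments."""
    values = {}
    for line in text.splitlines():
        line = line.strip()
        if not line or line.startswith("#") or "=" not in line:
            continue
        name, _, value = line.partition("=")
        values[name.strip()] = value.strip().strip("\"'")  # drop surrounding quotes
    return values


def has_api_key(env_path: Path) -> bool:
    """Hypothetical helper: True if the file exists and the key is non-empty."""
    if not env_path.is_file():
        return False
    return bool(parse_env(env_path.read_text(encoding="utf-8")).get(KEY_NAME))


if __name__ == "__main__":
    # Report presence only, so the key itself is never printed.
    print("Key found" if has_api_key(Path(".env")) else "Key missing or empty")
```

This only shows that a value is present. Whether the key is valid is something only a real API call can confirm.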

Running the Application

In the terminal, navigate to your project directory. You'll see the main project files, including main.py, mcp_client.py, and mcp_server.py.

To start the application, use one of these commands:

```bash
# If using UV (recommended)
uv run main.py

# If using standard Python
python main.py
```

When the application starts successfully, you'll see a chat prompt.

Check the baseline yourself. Type a question you can verify on sight, like "what's 1+1?". Don't settle for a reply appearing: confirm the answer is actually 2. A correct reply proves your API key, dependencies, and chat loop all work.
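
The gap between "something came back" and "the right answer came back" can be written down as code. In this sketch, the contains_answer helper and the sample replies are hypothetical. It looks for the expected value as a standalone token, so that 12 or 2.5 does not count as 2.

```python
import re


def contains_answer(reply: str, expected: str) -> bool:
    """Hypothetical helper: True if expected appears as a standalone token."""
    # Reject matches preceded by a word character or a dot (12, 0.2),
    # or followed by a word character or a decimal part (25, 2.5).
    pattern = rf"(?<![\w.]){re.escape(expected)}(?!\w|\.\d)"
    return re.search(pattern, reply) is not None


# Made-up replies: all three are non-empty, but only the first is correct.
for reply in ["1 + 1 = 2.", "The answer is 12", "Request failed"]:
    print(bool(reply), contains_answer(reply, "2"))
# True True
# True False
# True False
```

A token match is still a rough filter (a reply like "it is not 2" would pass), so reading the answer yourself remains the real check.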

Then type a second question, something like "what do the documents say?". Whatever comes back, it can't have come from the document tools, because you haven't built them yet. The reply is the model answering on its own. Notice which component will own that work once it exists: the server manages document operations, and the client handles your side of the conversation.
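
Once tools exist, the conversation history can tell you which path a reply took. In Anthropic's Messages API, a tool request appears as a tool_use content block in an assistant message, and the output goes back as a tool_result block. The sketch below assumes the history is kept as plain dictionaries in that shape, which may differ from how the project stores it. The tools_called helper, the id, and both transcripts are made up for illustration.

```python
def tools_called(messages: list) -> list:
    """Hypothetical helper: names of the tools the assistant asked to run."""
    names = []
    for message in messages:
        content = message["content"]
        # Plain-string content holds no blocks, so it cannot contain a tool request.
        if message["role"] != "assistant" or isinstance(content, str):
            continue
        names.extend(block["name"] for block in content if block["type"] == "tool_use")
    return names


# Made-up transcript: the model answers on its own.
model_only = [
    {"role": "user", "content": "what do the documents say?"},
    {"role": "assistant", "content": [{"type": "text", "text": "I can't see any."}]},
]

# Made-up transcript: the answer passes through the read_doc_contents tool.
through_tool = [
    {"role": "user", "content": "what does report.txt say?"},
    {"role": "assistant", "content": [
        {"type": "tool_use", "id": "call_1", "name": "read_doc_contents",
         "input": {"doc_id": "report.txt"}},
    ]},
    {"role": "user", "content": [
        {"type": "tool_result", "tool_use_id": "call_1", "content": "Status: draft"},
    ]},
    {"role": "assistant", "content": [{"type": "text", "text": "It says: Status: draft"}]},
]

print(tools_called(model_only))    # []
print(tools_called(through_tool))  # ['read_doc_contents']
```

An empty list means the text came from the model alone, however confident it sounds.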

The habit behind this check: match how carefully you verify to the cost of being wrong. A broken setup here costs you every later lesson built on top of it; checking costs two questions.

A Check Worth Keeping

The behavior to carry beyond this project: every time you add a new layer to an API project, whether a tool, a data source, or an MCP server, ask the running system one question whose answer you already know before you build the next layer. A baseline you have verified is the only baseline you can debug against.
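
One way to keep that habit is a short list of known-answer questions, one per layer, that you rerun after each addition. This is a minimal sketch, assuming some function ask takes a question and returns the system's reply as text. The layer names, questions, expected answers, and the fake_ask stand-in are all hypothetical.

```python
from typing import Callable, Optional

# Hypothetical checks, ordered from the lowest layer up: (layer, question, known answer).
BASELINES = [
    ("chat loop", "what's 1+1?", "2"),
    ("read tool", "what status does report.txt list?", "draft"),
]


def first_broken_layer(ask: Callable[[str], str]) -> Optional[str]:
    """Return the lowest layer whose reply lacks the known answer, or None."""
    for layer, question, expected in BASELINES:
        # Loose case-insensitive substring match, kept simple for the sketch.
        if expected.lower() not in ask(question).lower():
            return layer
    return None


def fake_ask(question: str) -> str:
    """Stand-in for the running system: chat works, document tools do not exist yet."""
    return "2" if "1+1" in question else "I can't access any documents."


print(first_broken_layer(fake_ask))  # read tool
```

Stopping at the first failure is deliberate: higher layers depend on lower ones, so the lowest failing layer is usually the place to start debugging.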

With the basic setup complete, we're ready to start implementing MCP features and exploring how clients and servers communicate through the Model Context Protocol.

Downloads

  • Starter project (cli_project.zip)

    The chatbot project you build on for the rest of this section.

  • Completed project (cli_project_COMPLETE.zip)

    The finished version, for checking your work.
