Prompt caching is a feature that speeds up Claude's responses and reduces their cost by reusing computational work from previous requests. Instead of throwing away all the processing work after each request, Claude can save it and reuse it when you send the same content again.

How Claude Normally Processes Requests

To understand prompt caching, let's first look at what happens during a typical request without caching enabled.

[Figure: A typical request. Our server sends Claude a user message, "Summarize this long text:", followed by a text placeholder.]

When you send a message to Claude, it doesn't immediately start generating a response. It first does a large amount of preprocessing work on your input. The first three of the steps below operate on the input message only; the fourth generates the summary Claude returns:

  • Tokenizes the prompt into smaller pieces
  • Creates embeddings for each token
  • Adds context based on surrounding text
  • Only then generates the actual output text

After sending you the response, Claude throws away all this computational work: the tokenization, embeddings, and context analysis are all discarded.

[Figure: Claude says "I'm ready to process the next request!" while the four steps listed above sit in a dashed box labeled "Trash".]
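To make the four steps concrete, here is a toy sketch of an uncached request. Every function in it is a hypothetical stand-in: whitespace splitting replaces a real tokenizer, a single number replaces an embedding vector, and a running mean replaces the model's context step. It only illustrates the order of the work and where that work ends up.

```python
def tokenize(text):
    """Toy tokenizer (assumption): split on whitespace."""
    return text.split()


def embed(token):
    """Toy embedding (assumption): one number instead of a learned vector."""
    return float(len(token))


def add_context(embeddings):
    """Toy context step (assumption): mean of each value and all earlier ones."""
    total, context = 0.0, []
    for count, value in enumerate(embeddings, start=1):
        total += value
        context.append(total / count)
    return context


def handle_request(prompt):
    tokens = tokenize(prompt)                   # step 1: tokenize
    embeddings = [embed(t) for t in tokens]     # step 2: embed each token
    context = add_context(embeddings)           # step 3: add context
    # Step 4: produce a placeholder reply. Only the reply is returned.
    return f"summary built from {len(context)} tokens"


print(handle_request("Summarize this long text: one two three"))
# prints "summary built from 7 tokens"
```

The variables `tokens`, `embeddings`, and `context` are local, so they disappear as soon as the function returns. That is the "Trash" box: a second call with the same prompt recomputes all three from scratch.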

The Problem with Discarding Work

This becomes inefficient when you make follow-up requests that include the same content. For example, consider a conversation where you ask Claude to refine its summary of the same long text:

[Figure: The follow-up request sends Claude the same summarize message as before, its summary, and a user message asking for more focus.]

Because the follow-up request resends the original message, Claude has to repeat the same preprocessing work on content it analyzed moments ago. As Claude might think to itself: "I just processed that message and threw away all the work I did. I could have reused it!"

[Figure: A follow-up request of three messages: a user request to summarize a long text, the summary, then a request for more focus.]
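A quick sketch shows how much of such a follow-up request is repeated. The message text and the 5,000-word document are made-up placeholders, and words stand in for tokens as a rough approximation.

```python
# Hypothetical document: 5,000 words of filler text.
LONG_TEXT = "word " * 5000

first_request = [
    {"role": "user", "content": "Summarize this long text: " + LONG_TEXT},
]

# The follow-up resends the first message, then adds two short ones.
follow_up = first_request + [
    {"role": "assistant", "content": "Here is a summary."},
    {"role": "user", "content": "Focus more on the conclusions."},
]


def count_words(messages):
    """Approximate input size in words (assumption: words stand in for tokens)."""
    return sum(len(message["content"].split()) for message in messages)


repeated = count_words(first_request)
total = count_words(follow_up)
print(f"{repeated} of {total} words were already processed")
# prints "5004 of 5013 words were already processed"
```

With these placeholder numbers, only nine words in the follow-up are new, yet without caching the whole input is preprocessed again.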

How Prompt Caching Solves This

Prompt caching changes this workflow by saving the preprocessing work instead of discarding it:

[Figure: Claude's preprocessing steps, such as tokenizing the prompt, now sit in the "Cache" box, and the "Trash" box is empty.]

When you make an initial request with caching enabled, Claude performs all the usual preprocessing but stores the results in a cache instead of throwing them away. The cache acts like a lookup table that says, "If I see this message again, I'll reuse the work I already did." The match must be exact: a later request benefits only if it begins with the same content that was cached.

[Figure: A cache table pairing a user message that asks Claude to summarize a long text with the three preprocessing steps it saves.]
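The lookup-table idea can be sketched in a few lines. This is a simplified model, not Claude's actual implementation: the `PromptCache` class is hypothetical, it keys entries on a hash of the leading messages, and splitting on whitespace stands in for the real preprocessing.

```python
import hashlib
import json


class PromptCache:
    """Hypothetical lookup table from a message prefix to its saved work."""

    def __init__(self):
        self.table = {}
        self.messages_processed = 0  # counts messages processed from scratch

    @staticmethod
    def _key(prefix):
        # Any change to the prefix produces a different key, so matches are exact.
        encoded = json.dumps(prefix, sort_keys=True).encode("utf-8")
        return hashlib.sha256(encoded).hexdigest()

    def preprocess(self, messages):
        work, start = [], 0
        # Find the longest leading run of messages that is already cached.
        for n in range(len(messages), 0, -1):
            saved = self.table.get(self._key(messages[:n]))
            if saved is not None:
                work, start = list(saved), n
                break
        # Process only the remaining messages, saving each new prefix.
        for n in range(start, len(messages)):
            work.append(messages[n]["content"].split())  # toy preprocessing
            self.messages_processed += 1
            self.table[self._key(messages[: n + 1])] = list(work)
        return work


cache = PromptCache()
first = [{"role": "user", "content": "Summarize this long text: ..."}]
follow_up = first + [
    {"role": "assistant", "content": "Here is a summary."},
    {"role": "user", "content": "Add more focus."},
]
cache.preprocess(first)      # processes 1 message and writes it to the cache
cache.preprocess(follow_up)  # reuses the first message, processes the other 2
print(cache.messages_processed)  # prints 3
```

Without the table, the two calls would process four messages in total. The key covers everything up to and including a message, so editing an early message also invalidates the saved work for every message after it.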

Key Benefits and Limitations

Prompt caching offers several advantages:

  • Faster responses: Requests that reuse cached content skip that preprocessing, so they return sooner
  • Lower costs: Tokens read from the cache are billed at a lower rate than regular input tokens
  • Automatic optimization: Once caching is enabled, the initial request writes to the cache and follow-up requests read from it
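The write-then-read pattern makes the savings easy to estimate. A 5-minute cache write costs 1.25 times the regular input price, and a cache read costs 0.1 times that price at the standard rate; some models charge less for reads, such as 0.05 times on Claude Opus 5.6 and Claude Sonnet 5.6 and 0.025 times on Claude Fable 5.2. This sketch uses the standard rate and assumes every follow-up request hits the cache.

```python
WRITE_MULTIPLIER = 1.25  # price of a 5-minute cache write vs. regular input
READ_MULTIPLIER = 0.10   # standard price of a cache read vs. regular input


def uncached_cost(requests):
    """Cost of the shared content, in units of one regular uncached send."""
    return float(requests)


def cached_cost(requests):
    """One cache write, then one cache read for each later request."""
    return WRITE_MULTIPLIER + READ_MULTIPLIER * (requests - 1)


for n in (1, 2, 10):
    print(f"{n} requests: uncached {uncached_cost(n):.2f}, cached {cached_cost(n):.2f}")
# 1 requests: uncached 1.00, cached 1.25
# 2 requests: uncached 2.00, cached 1.35
# 10 requests: uncached 10.00, cached 2.15
```

At these rates, caching content that is sent only once costs slightly more, but a single reuse already pays back the write.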

However, there are important limitations to keep in mind:

  • Cache duration: By default, cached content lives for 5 minutes, and each reuse refreshes that timer at no extra cost. You can optionally extend the lifetime to 1 hour, which carries a higher cache-write price.
  • Limited use cases: Caching only helps when you repeatedly send the same content
  • High frequency requirement: Caching is most effective when the same content is reused often enough to arrive before the cached copy expires
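The duration and frequency limitations are two sides of the same timer. Here is a minimal model of that timer, using the 5-minute and 1-hour lifetimes described above. The `ExpiringCache` class and the request times are hypothetical.

```python
class ExpiringCache:
    """Hypothetical model of a cache whose timer restarts on every use."""

    def __init__(self, ttl_seconds=300):  # 300 seconds is the 5-minute default
        self.ttl_seconds = ttl_seconds
        self.expires_at = {}

    def request(self, key, now):
        """Return "read" if the entry is still alive at time `now`, else "write"."""
        alive = now < self.expires_at.get(key, float("-inf"))
        # Both a fresh write and a reuse restart the timer.
        self.expires_at[key] = now + self.ttl_seconds
        return "read" if alive else "write"


times = [0, 240, 480, 900]  # made-up request times, in seconds

five_minutes = ExpiringCache()
short_results = [five_minutes.request("doc", t) for t in times]
print(short_results)  # prints ['write', 'read', 'read', 'write']

one_hour = ExpiringCache(ttl_seconds=3600)
long_results = [one_hour.request("doc", t) for t in times]
print(long_results)  # prints ['write', 'read', 'read', 'read']
```

The request at 480 seconds still hits the 5-minute cache because the request at 240 seconds refreshed the timer. The 7-minute gap before the last request is too long, so the content has to be written again unless the 1-hour lifetime is used.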

Prompt caching works best for scenarios like document analysis workflows, where you're asking multiple questions about the same large document, or iterative editing tasks where the base content remains constant while you refine specific aspects.
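As a sketch of the document analysis case, the code below builds Messages API request bodies that mark a large document for caching with a `cache_control` field. The `build_request` helper, the model name, the document, and the questions are placeholders, and nothing is sent over the network. Check the current API reference for the exact options.

```python
def build_request(document, question, model="your-model-name"):
    """Hypothetical helper: stable document first, changing question last."""
    return {
        "model": model,  # placeholder: substitute a real model name
        "max_tokens": 1024,
        "messages": [
            {
                "role": "user",
                "content": [
                    {
                        "type": "text",
                        "text": document,
                        # Marks the content up to this block for caching.
                        "cache_control": {"type": "ephemeral"},
                    },
                    # The question comes after the marker, so it can change freely.
                    {"type": "text", "text": question},
                ],
            }
        ],
    }


document = "Full text of a large report. " * 1000  # placeholder document
questions = ["What are the main findings?", "Which risks are mentioned?"]
requests = [build_request(document, q) for q in questions]

# The cached block is identical in both requests; only the question differs.
first_blocks = [r["messages"][0]["content"][0] for r in requests]
print(first_blocks[0] == first_blocks[1])  # prints True
```

Putting the document before the question keeps the shared content at the start of every request, which is what allows later requests to reuse it. Very short prompts may fall below the model's minimum cacheable length and will not be cached.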