Prompt caching makes your API requests faster and cheaper when you repeatedly send the same content to Claude. Let's look at how to implement it effectively in your applications.

How Prompt Caching Works

When you enable prompt caching, the first request writes content to a cache, and follow-up requests read from that cache instead of processing the same content again. The cache has a 5-minute lifetime by default, and each time the cached content is used, that window refreshes at no extra cost. If you need a longer window, you can opt into a 1-hour cache duration for an additional cost. Caching is particularly valuable when you're sending:

  • Large system prompts (like a 6K-token coding assistant prompt)
  • Complex tool schemas (like detailed definitions for several tools)
  • Repeated message content

The key insight is that caching only helps if you repeatedly send identical content. In many applications this happens constantly, because the same tools and system prompt go out with every request.
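
To see how the refreshing lifetime plays out, here's a minimal sketch that models it locally. The ToyPromptCache class and the request timestamps are hypothetical; this illustrates the described behavior, not how the API is implemented internally.

```python
class ToyPromptCache:
    """Hypothetical toy model of a cache whose lifetime refreshes on use."""

    def __init__(self, ttl_seconds=300):  # 300 s = the 5-minute default
        self.ttl = ttl_seconds
        self.expires_at = {}  # content -> time at which the entry expires

    def request(self, content, now):
        expiry = self.expires_at.get(content)
        hit = expiry is not None and now < expiry
        # Both a write and a read restart the lifetime window
        self.expires_at[content] = now + self.ttl
        return "read" if hit else "write"


cache = ToyPromptCache()
# Made-up request times in seconds
events = [cache.request("big system prompt", t) for t in (0, 240, 480, 900)]
print(events)  # ['write', 'read', 'read', 'write']
```

The request at 480 seconds still hits, even though it comes 8 minutes after the first write, because the read at 240 seconds refreshed the window. The 7-minute gap before the last request lets the entry expire.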

Setting Up Tool Schema Caching

To cache your tool schemas, add a cache_control field to the last tool in your list. The marker covers everything up to and including that tool, so one marker caches the whole list. Here's how to do it without modifying your original tool definitions:

python
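# Assumes `tools` is a list of tool schemas and `params` is the request dict
if tools:
    # Copy the list so the caller's list is left untouched
    tools_clone = tools.copy()
    # Copy the last schema too, since list.copy() shares the inner dicts
    last_tool = tools_clone[-1].copy()
    last_tool["cache_control"] = {"type": "ephemeral"}
    tools_clone[-1] = last_tool
    params["tools"] = tools_clone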

This approach copies both the tools list and the last tool schema before adding the cache_control field. You could set tools[-1]["cache_control"] directly, but the marker would then stay on that tool's original definition. If you later reorder your tools, the stale marker moves with it and you end up with extra breakpoints in the middle of the list.
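
Here's a small sketch comparing the two approaches when the same tool dicts are reused in a different order. The helper functions and the stripped-down tool dicts (search, calc) are hypothetical.

```python
def mark_in_place(tools):
    # Mutates the caller's last tool dict
    tools[-1]["cache_control"] = {"type": "ephemeral"}
    return tools


def mark_with_copy(tools):
    # Marks a copy, leaving the caller's list and dicts unchanged
    tools_clone = tools.copy()
    last_tool = tools_clone[-1].copy()
    last_tool["cache_control"] = {"type": "ephemeral"}
    tools_clone[-1] = last_tool
    return tools_clone


def marked_after_reorder(mark):
    # Hypothetical minimal tools, reused across two calls
    search, calc = {"name": "search"}, {"name": "calc"}
    mark([search, calc])
    second = mark([calc, search])  # same dicts, new order
    return [t["name"] for t in second if "cache_control" in t]


print(marked_after_reorder(mark_in_place))   # ['calc', 'search']
print(marked_after_reorder(mark_with_copy))  # ['search']
```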

System Prompt Caching

To cache a system prompt, pass it as a list containing a text block with a cache_control field:

python
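# Assumes `system` is the prompt string and `params` is the request dict
if system:
    params["system"] = [
        {
            "type": "text",
            "text": system,
            # Marks the end of the content to cache
            "cache_control": {"type": "ephemeral"},
        }
    ]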

This converts your system prompt from a plain string into a content block, because a plain string has nowhere to attach the cache_control field.
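
The tool and system prompt snippets usually live together in the function that builds a request. Here's one way that might look. The build_params helper, the get_weather tool, the model placeholder, and the max_tokens value are all assumptions for illustration.

```python
def build_params(model, messages, system=None, tools=None, max_tokens=1000):
    """Hypothetical helper: build request params with cache breakpoints."""
    params = {"model": model, "max_tokens": max_tokens, "messages": messages}
    if tools:
        # Rebuild the list with a marked copy of the last tool
        marked = {**tools[-1], "cache_control": {"type": "ephemeral"}}
        params["tools"] = tools[:-1] + [marked]
    if system:
        params["system"] = [
            {"type": "text", "text": system, "cache_control": {"type": "ephemeral"}}
        ]
    return params


# Hypothetical tool schema
tools = [
    {
        "name": "get_weather",
        "description": "Get the weather for a city",
        "input_schema": {
            "type": "object",
            "properties": {"city": {"type": "string"}},
        },
    }
]
params = build_params(
    model="your-model-id",  # placeholder, replace with a real model ID
    messages=[{"role": "user", "content": "Hello"}],
    system="You are a coding assistant.",
    tools=tools,
)
```

With the Anthropic Python SDK, you could then send this with client.messages.create(**params). A prompt this short would likely be too small to be cached; real gains come from large tools and system prompts.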

Understanding Cache Behavior

When you run requests with caching enabled, the usage fields in the response show what happened:

  • First request: cache_creation_input_tokens shows how many tokens were written to the cache
  • Follow-up requests: cache_read_input_tokens shows the same number of tokens read back from the cache
  • Changed content: cache_creation_input_tokens rises above zero again as the new content is written
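
A quick way to confirm caching is working is to log these two fields on every response. This sketch assumes the usage data is available as a plain dict; the describe_cache_usage helper and the token counts are made up for illustration.

```python
def describe_cache_usage(usage):
    """Hypothetical helper: label a response by its cache usage fields."""
    # Treat missing or null fields as zero
    written = usage.get("cache_creation_input_tokens") or 0
    read = usage.get("cache_read_input_tokens") or 0
    if read and written:
        return "partial hit"
    if read:
        return "hit"
    if written:
        return "write"
    return "not cached"


# Made-up usage values for three consecutive requests
samples = [
    {"cache_creation_input_tokens": 7500, "cache_read_input_tokens": 0},
    {"cache_creation_input_tokens": 0, "cache_read_input_tokens": 7500},
    {"cache_creation_input_tokens": 6000, "cache_read_input_tokens": 1500},
]
labels = [describe_cache_usage(u) for u in samples]
print(labels)  # ['write', 'hit', 'partial hit']
```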

The cache requires an exact match. Changing even a single character in your tools or system prompt invalidates the cache for that component and for everything that comes after it in the request.
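
One easy way to trip over this is to put a changing value, such as the current time, inside the system prompt. The sketch below uses a SHA-256 hash purely as a stand-in for exact matching (an assumption, not the API's actual lookup), and the helper names and prompt text are hypothetical.

```python
import hashlib

BASE = "You are a coding assistant."  # hypothetical system prompt


def fingerprint(text):
    # Stand-in for exact matching: any change gives a different value
    return hashlib.sha256(text.encode("utf-8")).hexdigest()


def unstable(question, clock):
    # The time lands in the system prompt, so it changes on every request
    return {"system": f"{BASE} Time: {clock}", "user": question}


def stable(question, clock):
    # The time moves to the user message, so the system prompt stays fixed
    return {"system": BASE, "user": f"[Time: {clock}] {question}"}


def system_matches(build):
    first, second = build("Hi", "10:00"), build("Hi", "10:01")
    return fingerprint(first["system"]) == fingerprint(second["system"])


print(system_matches(unstable))  # False
print(system_matches(stable))    # True
```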

Cache Ordering and Breakpoints

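You can set multiple cache breakpoints (up to four) in a single request. Each breakpoint covers everything from the start of the request up to that point, so the order matters. Content is cached in this sequence: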

  1. Tools (if provided)
  2. System prompt (if provided)
  3. Messages
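
Messages can carry a breakpoint too, attached to a content block in the same way as the system prompt. Here's a minimal sketch that marks the end of a conversation. The mark_last_message helper and the sample conversation are hypothetical, and it assumes the final block is a type that accepts cache_control, such as text.

```python
import copy


def mark_last_message(messages):
    """Hypothetical helper: put a breakpoint on the final content block."""
    marked = copy.deepcopy(messages)  # keep the stored history unmarked
    last = marked[-1]
    if isinstance(last["content"], str):
        # Convert the string shorthand into a content block list
        last["content"] = [{"type": "text", "text": last["content"]}]
    last["content"][-1]["cache_control"] = {"type": "ephemeral"}
    return marked


history = [
    {"role": "user", "content": "Review this function."},
    {"role": "assistant", "content": "Please paste it."},
    {"role": "user", "content": "def add(a, b): return a + b"},
]
marked = mark_last_message(history)
```

Marking a copy on each turn keeps old breakpoints from piling up in the history as the conversation grows.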

If you change your system prompt but keep the same tools, you'll see a partial cache read (for the tools) and a cache write (for the new system prompt). You only get that partial read when the tools alone reach the model's minimum cacheable length, because a breakpoint whose content up to that point is under the minimum doesn't write anything. With this granular caching, the unchanged content before the first change is billed at the lower cache-read rate, and only the content from that change onward is processed again.
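
The following toy model works through both cases. It ignores expiry and assumes a breakpoint after each segment. The simulate helper and token counts are hypothetical, and the 4,096-token minimum is the one for Claude Haiku 4.5, the model this course uses, since the minimum varies by model.

```python
MIN_TOKENS = 4096  # minimum for Claude Haiku 4.5; check the minimum for your model


def simulate(cache, segments):
    """Hypothetical model: return (tokens_read, tokens_written).

    segments is an ordered list of (text, token_count) pairs,
    each ending in a breakpoint.
    """
    prefix, total, read, cacheable = (), 0, 0, 0
    for text, tokens in segments:
        prefix += (text,)
        total += tokens
        if total < MIN_TOKENS:
            continue  # too short so far: this breakpoint writes nothing
        if prefix in cache:
            read = total  # longest matching prefix seen so far
        cache.add(prefix)
        cacheable = total
    return read, cacheable - read


def change_system_prompt(tool_tokens):
    cache = set()
    simulate(cache, [("tools", tool_tokens), ("system A", 6000)])
    return simulate(cache, [("tools", tool_tokens), ("system B", 6000)])


print(change_system_prompt(5000))  # (5000, 6000): tools read, system written
print(change_system_prompt(400))   # (0, 6400): tools too short to cache alone
```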

Practical Considerations

Prompt caching is most effective when you have:

  • Consistent tool schemas across requests
  • Stable system prompts
  • Multiple requests that begin with the same content

Remember that the default cache lasts 5 minutes (refreshed on each use), with a 1-hour option at additional cost. It's designed for applications that call the API frequently, not for long-term storage.
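
To get a feel for which duration fits your traffic, here's a rough sketch comparing the cost of a cached prefix over evenly spaced requests. The price multipliers and the relative_cost helper are assumptions for illustration, so check current pricing before relying on the numbers.

```python
# Assumed multipliers, relative to the normal input token price
WRITE_MULTIPLIER = {300: 1.25, 3600: 2.0}  # keyed by lifetime in seconds
READ_MULTIPLIER = 0.1


def relative_cost(n_requests, gap_seconds, ttl_seconds):
    """Hypothetical helper: cost in units of one uncached prefix."""
    # Each read refreshes the window, so only the gap between requests matters
    reads = n_requests - 1 if gap_seconds < ttl_seconds else 0
    writes = n_requests - reads
    return writes * WRITE_MULTIPLIER[ttl_seconds] + reads * READ_MULTIPLIER


for gap in (60, 600):
    five_min = relative_cost(10, gap, 300)
    one_hour = relative_cost(10, gap, 3600)
    print(f"gap={gap}s 5m={five_min:.2f} 1h={one_hour:.2f} uncached=10.00")
# gap=60s 5m=2.15 1h=2.90 uncached=10.00
# gap=600s 5m=12.50 1h=2.90 uncached=10.00
```

Under these assumptions, the 5-minute cache is cheapest when requests arrive every minute. With 10-minute gaps it expires every time and costs more than not caching at all, while the 1-hour cache still pays off.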