When you work with Claude, writing a good prompt is just the beginning. To build reliable AI applications, you need to understand two critical concepts: prompt engineering and prompt evaluation. Prompt engineering gives you techniques for writing better prompts, while prompt evaluation helps you measure how well those prompts actually work.

[Figure: Improving and evaluating prompts. Side-by-side definitions of prompt engineering and prompt evaluation, described below.]

Prompt Engineering vs Prompt Evaluation

Prompt engineering is your toolkit for crafting effective prompts. It includes techniques like:

  • Multishot prompting
  • Structuring with XML tags
  • Many other best practices

These techniques help Claude understand exactly what you're asking for and how you want it to respond.
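
Here is a minimal sketch of the first two techniques used together: worked examples (multishot prompting) wrapped in XML tags that separate them from the actual input. The sentiment task, the example reviews, the tag names, and the build_prompt helper are all hypothetical choices for illustration.

```python
from xml.sax.saxutils import escape

# Hypothetical (input, expected label) pairs used as the "shots".
EXAMPLES = [
    ("The battery lasts all day.", "positive"),
    ("It broke after one week.", "negative"),
]


def build_prompt(review: str) -> str:
    """Hypothetical helper: combine instructions, examples, and input."""
    # Each example gets its own tagged block. Tag names are an assumption.
    shots = "\n".join(
        f"<example>\n<review>{escape(text)}</review>\n"
        f"<label>{label}</label>\n</example>"
        for text, label in EXAMPLES
    )
    # escape() replaces &, <, and > so the input cannot close our tags.
    return (
        "Classify the review as positive or negative. "
        "Reply with the label only.\n\n"
        f"<examples>\n{shots}\n</examples>\n\n"
        f"<review>{escape(review)}</review>"
    )


print(build_prompt("Setup took two minutes and it just works."))
```

The examples show the response format you want, and the tags make it clear which text is an example and which is the input to classify.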

Prompt evaluation takes a different approach. Instead of focusing on how to write prompts, it's about measuring their effectiveness through automated testing. You can:

  • Test outputs against expected answers
  • Compare different versions of the same prompt
  • Review outputs for errors
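
These three activities can be sketched as one small loop. This is only an illustration: the test cases, the two prompt versions, and the evaluate helper are hypothetical, exact-match scoring is just one simple way to grade, and fake_model is a stand-in for a real call to Claude so the example runs offline.

```python
from dataclasses import dataclass
from typing import Callable


@dataclass
class Case:
    text: str      # Input inserted into the prompt template
    expected: str  # Lowercase answer we expect back


def evaluate(template: str, cases: list[Case], model: Callable[[str], str]):
    """Hypothetical helper: return (pass rate, failing cases with outputs)."""
    failures = []
    for case in cases:
        output = model(template.format(text=case.text))
        # Assumption: exact match after trimming and lowercasing.
        if output.strip().lower() != case.expected:
            failures.append((case, output))
    return (len(cases) - len(failures)) / len(cases), failures


def fake_model(prompt: str) -> str:
    """Stand-in for a real model call, not how Claude behaves."""
    label = "negative" if "broke" in prompt.lower() else "positive"
    return label if "one word" in prompt else f"The sentiment is {label}."


CASES = [
    Case("Works great.", "positive"),
    Case("It broke on day two.", "negative"),
    Case("Never again.", "negative"),
]
VERSIONS = {
    "v1": "Classify the sentiment: {text}",
    "v2": "Classify the sentiment in one word: {text}",
}

for name, template in VERSIONS.items():
    score, failures = evaluate(template, CASES, fake_model)
    print(f"{name}: {score:.0%}")  # v1: 0%, v2: 67%
    for case, output in failures:  # Keep failing outputs for manual review
        print(f"  {case.text!r} -> {output!r}")
```

Returning the failures alongside the score matters: the score tells you which version is better, and the failing outputs tell you what to fix next.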

Three Paths After Writing a Prompt

Once you've drafted a prompt, you typically face three options for what to do next:

[Figure: Diagram branching from drafting a prompt into the three options and their tradeoffs, described below.]

Option 1: Test the prompt once and decide it's good enough. The prompt then carries a significant risk of breaking in production when users provide unexpected inputs.

Option 2: Test the prompt a few times and tweak it to handle a corner case or two. This is better than Option 1, but users will still often provide inputs that you haven't considered.

Option 3: Run the prompt through an evaluation pipeline to score it, then iterate on the prompt based on objective metrics. This approach takes more work and costs more, but it gives you much more confidence in your prompt's reliability.
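
A rough back-of-the-envelope calculation shows why the number of test cases matters. Assume, purely for illustration, that a prompt fails on 10% of real inputs and that each test is an independent random draw from those inputs. The chance that every one of n tests passes, hiding the problem entirely, is then (1 - failure rate) raised to the power n. The failure rate, the test counts, and the function name are all assumptions.

```python
def miss_probability(failure_rate: float, num_tests: int) -> float:
    """Chance that all tests pass, assuming independent random inputs."""
    return (1 - failure_rate) ** num_tests


FAILURE_RATE = 0.10  # Assumption: the prompt fails on 1 in 10 real inputs

# Hypothetical test counts, loosely matching Options 1, 2, and 3.
for num_tests in (1, 3, 50):
    chance = miss_probability(FAILURE_RATE, num_tests)
    print(f"{num_tests} test(s): {chance:.1%} chance of seeing no failure")
# 1 test(s): 90.0% chance of seeing no failure
# 3 test(s): 72.9% chance of seeing no failure
# 50 test(s): 0.5% chance of seeing no failure
```

Inputs you pick by hand are not random draws and tend to be the ones you already expected, so a quick manual check may well do worse than these numbers suggest.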

Why Most Engineers Fall Into Testing Traps

Options 1 and 2 are traps that most engineers fall into, myself included. It's easy to write a prompt for a serious application and not test it thoroughly enough, because we tend to underestimate how many edge cases real users will hit.

Once you deploy a prompt to production, users will interact with it in ways you never anticipated. A prompt that seemed solid during limited testing can quickly break down when faced with the full variety of real-world inputs.

The Evaluation-First Approach

Option 3 is a more systematic approach to prompt development. By running your prompt through an evaluation pipeline, you get objective metrics about its performance across a much broader range of test cases than you could check by hand. This data-driven approach lets you:

  • Identify weaknesses before they become production issues
  • Compare different prompt versions objectively
  • Iterate with confidence based on measurable improvements
  • Build more reliable AI applications
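
One possible way to act on evaluation results is sketched here: break scores down by input category to find weak spots, and accept a new prompt version only if it scores higher without breaking cases that used to pass. The categories, the pass/fail results, the helper names, and the acceptance rule are all made up for illustration.

```python
from collections import defaultdict

# Hypothetical test case IDs, their categories, and pass/fail results.
CATEGORY = {
    "t1": "typical", "t2": "typical", "t3": "typical",
    "e1": "empty_input", "m1": "mixed_language",
}
baseline = {"t1": True, "t2": False, "t3": False, "e1": True, "m1": False}
candidate = {"t1": True, "t2": True, "t3": True, "e1": False, "m1": False}


def rates_by_category(results: dict[str, bool]) -> dict[str, float]:
    """Pass rate per category, to show where a prompt is weak."""
    groups = defaultdict(list)
    for case_id, passed in results.items():
        groups[CATEGORY[case_id]].append(passed)
    return {cat: sum(vals) / len(vals) for cat, vals in groups.items()}


def regressions(old: dict[str, bool], new: dict[str, bool]) -> list[str]:
    """Cases that passed with the old prompt but fail with the new one."""
    return [case_id for case_id in old if old[case_id] and not new[case_id]]


def should_accept(old: dict[str, bool], new: dict[str, bool]) -> bool:
    """Assumed rule: more passes overall and no regressions."""
    return sum(new.values()) > sum(old.values()) and not regressions(old, new)


print(rates_by_category(candidate))
# {'typical': 1.0, 'empty_input': 0.0, 'mixed_language': 0.0}
print(regressions(baseline, candidate))    # ['e1']
print(should_accept(baseline, candidate))  # False
```

In this made-up run the new version passes three cases instead of two, yet it now fails on empty input. The overall score alone would have hidden that regression.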

This approach requires more upfront investment in time and testing infrastructure, but it pays off in a more reliable final application. The goal is to catch problems during development rather than after your users encounter them.