In MCP, a prompt defines a set of user and assistant messages that the client can request from the server. Prompts should be high quality, well tested, and relevant to the overall purpose of the MCP server.

[Figure: MCP server code defining a prompt named "format" that rewrites the contents of a document in Markdown format.]

Implementing List Prompts

The first step is implementing the list_prompts method in your MCP client. This method retrieves all available prompts from the server:

python
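# Method of your MCP client class; requires: from mcp import types
async def list_prompts(self) -> list[types.Prompt]:
    # Ask the server for every prompt it exposes
    result = await self.session().list_prompts()
    return result.prompts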

This implementation calls the session's list_prompts method and returns the list stored in the result's prompts field.
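
To see the method in action without a running server, here is a minimal sketch that swaps in a fake session. Prompt, ListPromptsResult, FakeSession, Client, and the description text are hypothetical stand-ins for illustration, not the real MCP SDK types.

```python
import asyncio
from dataclasses import dataclass


@dataclass
class Prompt:
    """Hypothetical stand-in for types.Prompt."""
    name: str
    description: str


@dataclass
class ListPromptsResult:
    """Hypothetical wrapper exposing a prompts field."""
    prompts: list[Prompt]


class FakeSession:
    """Hypothetical session that returns a fixed list instead of calling a server."""

    async def list_prompts(self) -> ListPromptsResult:
        return ListPromptsResult(
            prompts=[Prompt("format", "Rewrite a document in Markdown format")]
        )


class Client:
    """Hypothetical client holding a session."""

    def __init__(self, session: FakeSession) -> None:
        self._session = session

    def session(self) -> FakeSession:
        return self._session

    async def list_prompts(self) -> list[Prompt]:
        # Unwrap the result object and hand back only the list
        result = await self.session().list_prompts()
        return result.prompts


prompts = asyncio.run(Client(FakeSession()).list_prompts())
for p in prompts:
    print(f"/{p.name}: {p.description}")
# prints "/format: Rewrite a document in Markdown format"
```

Unwrapping the result inside the client means the rest of your application works with a plain list.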

Getting Individual Prompts

The get_prompt method retrieves a specific prompt with its arguments already interpolated. The arguments you supply in the request are passed to the server's prompt function as keyword arguments:

python
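# Method of your MCP client class; requires: from mcp import types
async def get_prompt(self, prompt_name: str, args: dict[str, str]) -> list[types.PromptMessage]:
    # The server renders the prompt with args and returns the resulting messages
    result = await self.session().get_prompt(prompt_name, args)
    return result.messages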

The method returns the messages from the result, which form a conversation that can be fed directly into Claude.
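
The sketch below shows one way to copy each returned message object into a dictionary of role and content blocks, assuming text-only prompts. TextContent and PromptMessage are simplified stand-ins for the SDK types, and to_claude_messages is a hypothetical helper.

```python
from dataclasses import dataclass


@dataclass
class TextContent:
    """Simplified stand-in (assumption) for a text content object."""
    text: str
    type: str = "text"


@dataclass
class PromptMessage:
    """Simplified stand-in (assumption) for one returned prompt message."""
    role: str  # "user" or "assistant"
    content: TextContent


def to_claude_messages(messages: list[PromptMessage]) -> list[dict]:
    """Hypothetical helper: map prompt messages to role/content dictionaries."""
    converted = []
    for message in messages:
        # This sketch only handles text; fail loudly on anything else
        if message.content.type != "text":
            raise ValueError(f"unsupported content type: {message.content.type}")
        converted.append({
            "role": message.role,
            "content": [{"type": "text", "text": message.content.text}],
        })
    return converted


conversation = to_claude_messages(
    [PromptMessage("user", TextContent("Format plan.md as Markdown."))]
)
print(conversation)
```

Raising on unknown content types avoids silently dropping part of a prompt.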

How Prompt Arguments Work

When you define a prompt function on the server side, it can accept parameters. For example, a document formatting prompt might expect a doc_id parameter:

python
def format_document(doc_id: str) -> str:
    # The doc_id gets interpolated into the prompt (example wording)
    return f"Rewrite the document {doc_id} in Markdown format."

When the client calls get_prompt, the keys in the arguments dictionary must match the prompt function's parameter names (here, doc_id). The MCP server passes them to the function as keyword arguments, which lets it insert dynamic content into the prompt template.
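
A minimal sketch of that dispatch, using a plain dictionary as the prompt registry. The PROMPTS registry, the prompt decorator, render_prompt, and the prompt wording are hypothetical; a real MCP server handles registration and validation for you.

```python
from typing import Callable

# Hypothetical registry mapping prompt names to prompt functions
PROMPTS: dict[str, Callable[..., str]] = {}


def prompt(name: str):
    """Hypothetical decorator that registers a function under a prompt name."""
    def register(func: Callable[..., str]) -> Callable[..., str]:
        PROMPTS[name] = func
        return func
    return register


@prompt("format")
def format_document(doc_id: str) -> str:
    # Example wording; doc_id is interpolated into the template
    return f"Rewrite the document {doc_id} in Markdown format."


def render_prompt(prompt_name: str, args: dict[str, str]) -> str:
    """Hypothetical server-side step: unpack args as keyword arguments."""
    return PROMPTS[prompt_name](**args)


text = render_prompt("format", {"doc_id": "plan.md"})
print(text)  # prints "Rewrite the document plan.md in Markdown format."
```

In this sketch, sending a mismatched key such as {"document": "plan.md"} raises a TypeError, because format_document has no parameter with that name.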

Testing Prompts in the CLI

Once both methods are implemented, you can test prompts through the command-line interface. Typing a forward slash lists the available prompts as commands. After you select one, the CLI may ask you to choose from available options (such as document IDs), and then it sends the complete prompt to Claude.

[Figure: Terminal running uv run main.py with "/format plan.md" typed and a file autocomplete list with plan.md highlighted.]
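
One way such autocomplete could work is sketched below; it is not the course CLI's actual code. The complete function, the "summarize" prompt, and report.md are hypothetical, and the sketch assumes each prompt takes a single document ID.

```python
def complete(text: str, prompt_names: list[str], doc_ids: list[str]) -> list[str]:
    """Hypothetical completer for slash commands."""
    if not text.startswith("/"):
        return []  # Ordinary chat input, nothing to suggest

    command, space, partial = text[1:].partition(" ")
    if not space:
        # Still typing the command: suggest matching prompt names
        return [f"/{name}" for name in prompt_names if name.startswith(command)]
    if command in prompt_names:
        # Command chosen: suggest matching document IDs
        return [doc for doc in doc_ids if doc.startswith(partial)]
    return []


names = ["format", "summarize"]    # "summarize" is hypothetical
docs = ["plan.md", "report.md"]    # "report.md" is hypothetical

print(complete("/", names, docs))           # ['/format', '/summarize']
print(complete("/format pl", names, docs))  # ['plan.md']
```

The prompt names would come from list_prompts, so new server prompts show up as commands without changes to the CLI.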

The workflow looks like this:

  1. The user selects a prompt (like "format")
  2. The CLI asks for required arguments (like which document to format)
  3. The prompt is sent to Claude with the interpolated values
  4. Claude can then use tools to fetch additional data and complete the task
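
The four steps can be sketched end to end with everything faked locally. All names here (DOCS, PROMPT_ARGS, read_doc, fake_claude, run_prompt) are hypothetical, and fake_claude returns a single content block rather than a full response.

```python
from typing import Callable

DOCS = {"plan.md": "Project plan"}      # Hypothetical document store
PROMPT_ARGS = {"format": ["doc_id"]}    # Hypothetical required arguments


def get_prompt(name: str, args: dict[str, str]) -> list[dict]:
    # Example wording; ends with the document ID
    return [{"role": "user", "content": f"Please {name} as Markdown: {args['doc_id']}"}]


def read_doc(doc_id: str) -> str:
    """Hypothetical tool that fetches a document's contents."""
    return DOCS[doc_id]


TOOLS = {"read_doc": read_doc}


def fake_claude(messages: list[dict]) -> dict:
    """Scripted stand-in: request the document first, then answer."""
    last = messages[-1]
    if isinstance(last["content"], list):  # a tool_result block came back
        return {"type": "text", "text": f"# {last['content'][0]['content']}"}
    doc_id = last["content"].split()[-1]
    return {"type": "tool_use", "id": "toolu_1", "name": "read_doc", "input": {"doc_id": doc_id}}


def run_prompt(name: str, ask: Callable[[str], str]) -> str:
    # Step 1 is the caller choosing name; step 2 collects each required argument
    args = {arg: ask(arg) for arg in PROMPT_ARGS[name]}
    # Step 3: send the interpolated prompt
    messages = get_prompt(name, args)
    # Step 4: run requested tools until a text reply arrives
    while True:
        reply = fake_claude(messages)
        if reply["type"] == "text":
            return reply["text"]
        output = TOOLS[reply["name"]](**reply["input"])
        messages.append({"role": "assistant", "content": [reply]})
        messages.append({
            "role": "user",
            "content": [{"type": "tool_result", "tool_use_id": reply["id"], "content": output}],
        })


answer = run_prompt("format", ask=lambda arg: "plan.md")
print(answer)  # prints "# Project plan"
```

Note that the prompt carries only the document ID; the contents arrive later through the tool call.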

[Figure: Terminal showing Markdown output, with a resource table row reading "Development Team 5 FTE Phases 1-5" and a Risk Management section.]

Prompt Best Practices

When creating prompts for your MCP server:

  • Make them relevant to your server's purpose
  • Test them thoroughly before deployment
  • Use clear, specific instructions
  • Design them to work well with your available tools
  • Consider what arguments users will need to provide
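
Because a prompt function is ordinary Python, the testing and argument points can be checked directly. This is a minimal sketch; missing_arguments is a hypothetical helper and the prompt wording is an example.

```python
import inspect
from typing import Callable


def format_document(doc_id: str) -> str:
    # Example wording for the prompt under test
    return f"Rewrite the document {doc_id} in Markdown format."


def missing_arguments(func: Callable, args: dict[str, str]) -> list[str]:
    """Hypothetical helper: list required parameters absent from args."""
    variadic = (inspect.Parameter.VAR_POSITIONAL, inspect.Parameter.VAR_KEYWORD)
    return [
        p.name
        for p in inspect.signature(func).parameters.values()
        if p.default is inspect.Parameter.empty  # No default, so it is required
        and p.kind not in variadic
        and p.name not in args
    ]


# The rendered prompt should mention the argument it was given
assert "plan.md" in format_document("plan.md")

print(missing_arguments(format_document, {}))  # ['doc_id']
```

Checks like these catch interpolation and argument mistakes; judging the quality of Claude's response still requires running the prompt.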

Prompts combine predefined instructions with user-supplied arguments: Claude gets a structured starting point for a complex task, and parameters adapt that starting point to each request.