Providing examples in your prompts is one of the most effective prompt engineering techniques you'll use. This approach, known as "one-shot" or "multi-shot" prompting, involves giving Claude sample input/output pairs to guide its responses.

How Examples Work

Let's look at a sentiment analysis example. Say you want Claude to categorize whether a tweet is positive or negative:

[Figure: The prompt for the tweet quoted below. It wraps the tweet in <input_tweet> tags and asks for "Positive" or "Negative".]

The challenge here is sarcasm. A tweet like "Yeah, sure, that was the best movie I've seen since 'Plan 9 from Outer Space'" looks positive on the surface, but it's actually sarcastic and negative (Plan 9 is widely regarded as one of the worst movies ever made).
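
Here's a minimal sketch of that starting point: an instruction-only prompt with no examples. The input_tweet tags and the two labels come from this lesson; the function name and the exact instruction wording are assumptions.

```python
def build_sentiment_prompt(tweet: str) -> str:
    """Build an instruction-only prompt with no examples (hypothetical helper)."""
    # Assumption: the instruction wording is illustrative.
    return (
        "Categorize the sentiment of the tweet below.\n\n"
        f"<input_tweet>\n{tweet}\n</input_tweet>\n\n"
        'Respond with only "Positive" or "Negative".'
    )


tweet = "Yeah, sure, that was the best movie I've seen since 'Plan 9 from Outer Space'"
prompt = build_sentiment_prompt(tweet)
print(prompt)
```

Nothing in this prompt says how to treat sarcasm, so a phrase like "best movie" can pull the answer toward "Positive".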

Adding Examples to Handle Corner Cases

To solve this, you can add examples that show Claude how to handle tricky cases:

[Figure: The sentiment prompt, now with two examples: "Great game tonight!" mapped to "Positive" and a sarcastic tweet mapped to "Negative".]

The improved prompt includes:

  • A clear positive example: "Great game tonight!" → "Positive"
  • A sarcastic example: "Oh yeah, I really needed a flight delay tonight! Excellent!" → "Negative"
  • Context explaining why sarcasm should be treated carefully

Notice that the examples are wrapped in XML tags like <sample_input> and <ideal_output>. The tags tell Claude which text is a sample input, which is the desired response, and which is the real input to classify.
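
One way to assemble such a prompt is sketched here. The two example tweets and the tag names come from this lesson; the function name, the instruction wording, and the sarcasm note are assumptions you'd adapt to your own task.

```python
# The two example pairs from the lesson: one plain, one sarcastic.
EXAMPLES = [
    ("Great game tonight!", "Positive"),
    ("Oh yeah, I really needed a flight delay tonight! Excellent!", "Negative"),
]


def build_prompt_with_examples(tweet, examples):
    """Combine instructions, tagged examples, and the real input (hypothetical helper)."""
    # Wrap each pair in the tags that mark it as a sample and its ideal answer.
    blocks = [
        f"<sample_input>\n{text}\n</sample_input>\n"
        f"<ideal_output>\n{label}\n</ideal_output>"
        for text, label in examples
    ]
    # Assumption: the instruction and sarcasm wording are illustrative.
    sections = [
        'Categorize the sentiment of the tweet as "Positive" or "Negative".',
        "Be careful with sarcasm: positive words can express a negative opinion.",
        "Here are example inputs with ideal responses:",
        *blocks,
        f"<input_tweet>\n{tweet}\n</input_tweet>",
    ]
    return "\n\n".join(sections)


prompt = build_prompt_with_examples(
    "Yeah, sure, that was the best movie I've seen since 'Plan 9 from Outer Space'",
    EXAMPLES,
)
print(prompt)
```

The real tweet gets its own input_tweet tags so it can't be confused with the samples.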

When to Use Examples

Examples are particularly useful for:

  • Capturing corner cases that instructions alone tend to miss
  • Defining complex output formats (like specific JSON structures)
  • Showing the exact style or tone you want
  • Demonstrating how to handle ambiguous inputs
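
For the output-format case, a small sketch: instead of describing a JSON structure in words, show one filled-in instance. The field names (sentiment, sarcastic) are hypothetical and not from this lesson.

```python
import json

sample_input = "Great game tonight!"

# Assumption: these field names are hypothetical; use your own schema.
ideal = {"sentiment": "Positive", "sarcastic": False}

# Serializing with json.dumps guarantees the example itself is valid JSON.
ideal_json = json.dumps(ideal, indent=2)

example = (
    f"<sample_input>\n{sample_input}\n</sample_input>\n"
    f"<ideal_output>\n{ideal_json}\n</ideal_output>"
)
print(example)
```

Generating the example from a real object, rather than typing it by hand, keeps stray commas or single quotes out of the format you're asking Claude to imitate.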

One-Shot vs Multi-Shot

One-Shot: Provide a single example to establish the pattern

Multi-Shot: Provide multiple examples to cover different scenarios

Use multi-shot when you need to cover several edge cases or show more than one type of valid response.
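
In code, the difference comes down to how many pairs you include. A minimal sketch, where render_examples and the plural intro line are assumptions:

```python
pairs = [
    ("Great game tonight!", "Positive"),
    ("Oh yeah, I really needed a flight delay tonight! Excellent!", "Negative"),
]


def render_examples(examples):
    """Render one or more tagged examples under an intro line (hypothetical helper)."""
    # Assumption: the plural intro wording is illustrative.
    if len(examples) == 1:
        intro = "Here is an example input with an ideal response:"
    else:
        intro = "Here are example inputs with ideal responses:"
    blocks = [
        f"<sample_input>\n{text}\n</sample_input>\n"
        f"<ideal_output>\n{label}\n</ideal_output>"
        for text, label in examples
    ]
    return "\n\n".join([intro, *blocks])


one_shot = render_examples(pairs[:1])  # establishes the pattern
multi_shot = render_examples(pairs)    # also covers the sarcastic case
print(one_shot)
print(multi_shot)
```

The one-shot version shows the format but never shows a "Negative" answer, which is why a second, contrasting example helps here.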

Finding Good Examples from Evaluations

When running prompt evaluations, look for your highest-scoring outputs to use as examples:

[Figure: Prompt Evaluation Report. Each row gives a meal plan test case, its criteria, Claude's output, and a score (here 10 and 8).]

Find responses that scored 10 (or your highest available score) and use those input/output pairs as examples in your prompt. This helps Claude understand what "perfect" output looks like for your specific use case.
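
A rough sketch of that selection step, assuming your evaluation results are a list of dicts. The keys (test_case, output, score), the function name, and the placeholder rows are all hypothetical.

```python
def select_top_examples(results, limit=2):
    """Return (input, output) pairs that earned the highest score (hypothetical helper)."""
    if not results:
        return []
    # Use the best score actually present, which may be lower than 10.
    best = max(row["score"] for row in results)
    top = [row for row in results if row["score"] == best]
    return [(row["test_case"], row["output"]) for row in top[:limit]]


# Assumption: placeholder rows standing in for a real evaluation report.
results = [
    {"test_case": "[test case A]", "output": "[meal plan A]", "score": 10},
    {"test_case": "[test case B]", "output": "[meal plan B]", "score": 8},
]

examples = select_top_examples(results)
print(examples)
```

If you move a test case into the prompt, consider leaving it out of later evaluation runs. Claude can now see that answer, so its score on that case no longer tells you much.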

Adding Context to Examples

Don't just provide the input/output pair; follow it with an explanation of why the output is good:

<ideal_output>
[Your example output here]
</ideal_output>

This example is well-structured, provides detailed information 
on food choices and quantities, and aligns with the athlete's 
goals and restrictions.

This additional context helps Claude understand the reasoning behind good responses, not just the format.
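
If you build prompts in code, the explanation can travel with each example. A minimal sketch, assuming a hypothetical format_example helper and placeholder input and output text:

```python
def format_example(sample_input, ideal_output, why_good):
    """Render one example followed by its explanation (hypothetical helper)."""
    # The explanation goes after the closing tag, so it reads as commentary
    # and not as part of the output Claude should imitate.
    return (
        f"<sample_input>\n{sample_input}\n</sample_input>\n\n"
        f"<ideal_output>\n{ideal_output}\n</ideal_output>\n\n"
        f"{why_good}"
    )


# Assumption: the bracketed strings are placeholders for your own content.
example = format_example(
    "[Your example input here]",
    "[Your example output here]",
    "This example is well-structured, provides detailed information "
    "on food choices and quantities, and aligns with the athlete's "
    "goals and restrictions.",
)
print(example)
```

Making why_good a required argument is a simple way to ensure no example goes in without its reasoning.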

Best Practices

  • Always use XML tags to structure your examples clearly
  • Be explicit about what you're showing: "Here is an example input with an ideal response"
  • Include examples that address your most common failure cases
  • Explain why your example outputs are considered ideal
  • Keep examples relevant to your specific task
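
To target your most common failure cases, one approach is to label each miss with a category and pick an example from the most frequent ones. This is a sketch under assumptions: the record keys, the category labels, the function name, and the third tweet are made up for illustration.

```python
from collections import Counter


def examples_for_common_failures(failures, top_n=1):
    """Pick one (input, expected) pair per most frequent category (hypothetical helper)."""
    counts = Counter(item["category"] for item in failures)
    picked = []
    for category, _count in counts.most_common(top_n):
        # Take the first recorded miss in this category as its representative.
        first = next(item for item in failures if item["category"] == category)
        picked.append((first["input"], first["expected"]))
    return picked


# Assumption: illustrative records, not real evaluation results.
failures = [
    {
        "category": "sarcasm",
        "input": "Oh yeah, I really needed a flight delay tonight! Excellent!",
        "expected": "Negative",
    },
    {
        "category": "sarcasm",
        "input": "Yeah, sure, that was the best movie I've seen since 'Plan 9 from Outer Space'",
        "expected": "Negative",
    },
    {"category": "negation", "input": "Not bad at all!", "expected": "Positive"},
]

chosen = examples_for_common_failures(failures)
print(chosen)
```

Raising top_n adds one example per additional category, so each new example covers a different kind of mistake.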

Examples work because they show rather than tell. Instead of describing exactly what you want in words, you demonstrate it directly. This makes Claude's responses more consistent and conveys subtle requirements that are hard to express in instructions alone.