Claude Academy
Quiz 1 of 8 · Building with the Claude API
Quiz on accessing Claude with the API
Quiz 1 · 6 min
Accessing Claude with the API
  Accessing the API
  Getting an API key
  Making a request
  Multi-turn conversations
  System prompts
  Temperature
  Response streaming
  Structured data
  Quiz on accessing Claude with the API

Prompt evaluation
  Prompt evaluation
  A typical eval workflow
  Generating test datasets
  Running the eval
  Model-based grading
  Code-based grading
  Quiz on prompt evaluation

Prompt engineering techniques
  Prompt engineering
  Being clear and direct
  Being specific
  Structure with XML tags
  Providing examples
  Quiz on prompt engineering techniques

Tool use with Claude
  Introducing tool use
  Project overview
  Tool functions
  Tool schemas
  Handling message blocks
  Sending tool results
  Multi-turn conversations with tools
  Implementing multiple turns
  Using multiple tools
  Fine-grained tool calling
  The text edit tool
  The web search tool
  Quiz on tool use with Claude

RAG and agentic search
  Introducing Retrieval-Augmented Generation
  Text chunking strategies
  Text embeddings
  The full RAG flow
  Implementing the RAG flow
  BM25 lexical search
  A multi-index RAG pipeline

Features of Claude
  Extended thinking
  Image support
  PDF support
  Citations
  Prompt caching
  Rules of prompt caching
  Prompt caching in action
  Code execution and the Files API
  Quiz on features of Claude

Model Context Protocol
  Introducing MCP
  MCP clients
  Project setup
  Defining tools with MCP
  The server inspector
  Implementing a client
  Defining resources
  Accessing resources
  Defining prompts
  Prompts in the client
  Quiz on Model Context Protocol

Anthropic apps - Claude Code and computer use
  Anthropic apps
  Claude Code setup
  Claude Code in action
  Enhancements with MCP servers

Agents and workflows
  Agents and workflows
  Parallelization workflows
  Chaining workflows
  Routing workflows
  Agents and tools
  Environment inspection
  Workflows vs. agents
  Quiz on agents and workflows

Final assessment
  Final assessment (quiz)

Completion badge