Claude Academy
Quiz 7 of 8 · Building with the Claude API
Quiz on Agents and Workflows
5 min
Accessing Claude with the API
Accessing the API
Getting an API key
Making a request
Multi-turn conversations
System prompts
Temperature
Response streaming
Structured data
Quiz on accessing Claude with the API
Prompt evaluation
Prompt evaluation
A typical eval workflow
Generating test datasets
Running the eval
Model-based grading
Code-based grading
Quiz on prompt evaluation
Prompt engineering techniques
Prompt engineering
Being clear and direct
Being specific
Structure with XML tags
Providing examples
Quiz on prompt engineering techniques
Tool use with Claude
Introducing tool use
Project overview
Tool functions
Tool schemas
Handling message blocks
Sending tool results
Multi-turn conversations with tools
Implementing multiple turns
Using multiple tools
Fine-grained tool calling
The text edit tool
The web search tool
Quiz on tool use with Claude
RAG and Agentic Search
Introducing Retrieval-Augmented Generation
Text chunking strategies
Text embeddings
The full RAG flow
Implementing the RAG flow
BM25 lexical search
A multi-index RAG pipeline
Features of Claude
Extended thinking
Image support
PDF support
Citations
Prompt caching
Rules of prompt caching
Prompt caching in action
Code execution and the Files API
Quiz on features of Claude
Model Context Protocol
Introducing MCP
MCP clients
Project setup
Defining tools with MCP
The server inspector
Implementing a client
Defining resources
Accessing resources
Defining prompts
Prompts in the client
Quiz on Model Context Protocol
Anthropic apps - Claude Code and computer use
Anthropic apps
Claude Code setup
Claude Code in action
Enhancements with MCP servers
Agents and workflows
Agents and workflows
Parallelization workflows
Chaining workflows
Routing workflows
Agents and tools
Environment inspection
Workflows vs agents
Quiz on Agents and Workflows
Final assessment
Final Assessment (Quiz)
Completion badge