Claude Academy
Quiz 5 of 8 · Building with the Claude API
Quiz on features of Claude
5 min
Accessing Claude with the API
Accessing the API
Getting an API key
Making a request
Multi-turn conversations
System prompts
Temperature
Response streaming
Structured data
Quiz on accessing Claude with the API
Prompt evaluation
Prompt evaluation
A typical eval workflow
Generating test datasets
Running the eval
Model-based grading
Code-based grading
Quiz on prompt evaluation
Prompt engineering techniques
Prompt engineering
Being clear and direct
Being specific
Structure with XML tags
Providing examples
Quiz on prompt engineering techniques
Tool use with Claude
Introducing tool use
Project overview
Tool functions
Tool schemas
Handling message blocks
Sending tool results
Multi-turn conversations with tools
Implementing multiple turns
Using multiple tools
Fine-grained tool calling
The text edit tool
The web search tool
Quiz on tool use with Claude
RAG and agentic search
Introducing Retrieval-Augmented Generation
Text chunking strategies
Text embeddings
The full RAG flow
Implementing the RAG flow
BM25 lexical search
A multi-index RAG pipeline
Features of Claude
Extended thinking
Image support
PDF support
Citations
Prompt caching
Rules of prompt caching
Prompt caching in action
Code execution and the Files API
Quiz on features of Claude
Model Context Protocol
Introducing MCP
MCP clients
Project setup
Defining tools with MCP
The server inspector
Implementing a client
Defining resources
Accessing resources
Defining prompts
Prompts in the client
Quiz on Model Context Protocol
Anthropic apps: Claude Code and computer use
Anthropic apps
Claude Code setup
Claude Code in action
Enhancements with MCP servers
Agents and workflows
Agents and workflows
Parallelization workflows
Chaining workflows
Routing workflows
Agents and tools
Environment inspection
Workflows vs. agents
Quiz on agents and workflows
Final assessment
Final assessment (quiz)
Completion badge