Claude Academy
Quiz 2 of 8 · Building with the Claude API
Quiz on prompt evaluation
Duration: 5 min
Accessing Claude with the API
  Accessing the API
  Getting an API key
  Making a request
  Multi-turn conversations
  System prompts
  Temperature
  Response streaming
  Structured data
  Quiz on accessing Claude with the API

Prompt evaluation
  Prompt evaluation
  A typical eval workflow
  Generating test datasets
  Running the eval
  Model-based grading
  Code-based grading
  Quiz on prompt evaluation

Prompt engineering techniques
  Prompt engineering
  Being clear and direct
  Being specific
  Structure with XML tags
  Providing examples
  Quiz on prompt engineering techniques

Tool use with Claude
  Introducing tool use
  Project overview
  Tool functions
  Tool schemas
  Handling message blocks
  Sending tool results
  Multi-turn conversations with tools
  Implementing multiple turns
  Using multiple tools
  Fine-grained tool calling
  The text edit tool
  The web search tool
  Quiz on tool use with Claude

RAG and agentic search
  Introducing Retrieval-Augmented Generation
  Text chunking strategies
  Text embeddings
  The full RAG flow
  Implementing the RAG flow
  BM25 lexical search
  A multi-index RAG pipeline

Features of Claude
  Extended thinking
  Image support
  PDF support
  Citations
  Prompt caching
  Rules of prompt caching
  Prompt caching in action
  Code execution and the Files API
  Quiz on features of Claude

Model Context Protocol
  Introducing MCP
  MCP clients
  Project setup
  Defining tools with MCP
  The server inspector
  Implementing a client
  Defining resources
  Accessing resources
  Defining prompts
  Prompts in the client
  Quiz on Model Context Protocol

Anthropic apps - Claude Code and computer use
  Anthropic apps
  Claude Code setup
  Claude Code in action
  Enhancements with MCP servers

Agents and workflows
  Agents and workflows
  Parallelization workflows
  Chaining workflows
  Routing workflows
  Agents and tools
  Environment inspection
  Workflows vs. agents
  Quiz on agents and workflows

Final assessment
  Final assessment (quiz)

Completion badge