Claude Academy
Quiz 4 of 8 · Building with the Claude API
Quiz on tool use with Claude
Quiz 4 · 5 min
Previous lesson: The web search tool
Next lesson: Introducing Retrieval Augmented Generation
Accessing Claude with the API
  Accessing the API
  Getting an API key
  Making a request
  Multi-turn conversations
  System prompts
  Temperature
  Response streaming
  Structured data
  Quiz on accessing Claude with the API

Prompt evaluation
  Prompt evaluation
  A typical eval workflow
  Generating test datasets
  Running the eval
  Model-based grading
  Code-based grading
  Quiz on prompt evaluation

Prompt engineering techniques
  Prompt engineering
  Being clear and direct
  Being specific
  Structure with XML tags
  Providing examples
  Quiz on prompt engineering techniques

Tool use with Claude
  Introducing tool use
  Project overview
  Tool functions
  Tool schemas
  Handling message blocks
  Sending tool results
  Multi-turn conversations with tools
  Implementing multiple turns
  Using multiple tools
  Fine-grained tool calling
  The text edit tool
  The web search tool
  Quiz on tool use with Claude

RAG and agentic search
  Introducing Retrieval Augmented Generation
  Text chunking strategies
  Text embeddings
  The full RAG flow
  Implementing the RAG flow
  BM25 lexical search
  A multi-index RAG pipeline

Features of Claude
  Extended thinking
  Image support
  PDF support
  Citations
  Prompt caching
  Rules of prompt caching
  Prompt caching in action
  Code execution and the Files API
  Quiz on features of Claude

Model Context Protocol
  Introducing MCP
  MCP clients
  Project setup
  Defining tools with MCP
  The server inspector
  Implementing a client
  Defining resources
  Accessing resources
  Defining prompts
  Prompts in the client
  Quiz on Model Context Protocol

Anthropic apps - Claude Code and computer use
  Anthropic apps
  Claude Code setup
  Claude Code in action
  Enhancements with MCP servers

Agents and workflows
  Agents and workflows
  Parallelization workflows
  Chaining workflows
  Routing workflows
  Agents and tools
  Environment inspection
  Workflows vs. agents
  Quiz on agents and workflows

Final assessment
  Final assessment (quiz)

Completion badge