Chat applications built on Claude face a significant user experience challenge: a response can take 10-30 seconds to generate, leaving users staring at a loading spinner. The solution is response streaming, which shows users the text chunk by chunk as Claude generates it, so the app feels much more responsive.

Figure: The chat app sends "What is quantum computing?" to our server, which relays it to Claude and gets an assistant message back.

The Problem with Standard Responses

In a typical chat setup, your server sends a user message to Claude and waits for the complete response before sending anything back to the client. For that entire wait, users get no sign that anything is happening.

Figure: Our server passes "What is quantum computing?" to Claude, which can take 10-30s to respond, while the app shows three dots in place of the AI reply.
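A small offline simulation can make that delay concrete. This is only a sketch: fake_stream and time_to_first_text are hypothetical helpers, and the 0.05-second delay per chunk is an arbitrary assumption, not a measured Claude latency.

```python
import time


def fake_stream(chunks, delay):
    """Hypothetical stand-in for Claude: yields one chunk after each delay."""
    for chunk in chunks:
        time.sleep(delay)
        yield chunk


def time_to_first_text(chunks, delay, streaming):
    """Hypothetical helper: seconds until the user could see any text."""
    start = time.perf_counter()
    stream = fake_stream(chunks, delay)
    if streaming:
        next(stream)   # Text is available as soon as the first chunk arrives
    else:
        list(stream)   # Nothing is available until every chunk has arrived
    return time.perf_counter() - start


chunks = ["Quantum", " computing", " is"]
delay = 0.05  # Assumed per-chunk delay, for illustration only
blocking = time_to_first_text(chunks, delay, streaming=False)
streamed = time_to_first_text(chunks, delay, streaming=True)
print(f"blocking: {blocking:.2f}s, streaming: {streamed:.2f}s")
```

In this model the blocking wait grows with the length of the reply, while the wait for the first streamed chunk stays about the same.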

How Streaming Works

With streaming enabled, Claude immediately sends an initial response indicating that it has received your request and is starting to generate text. You then receive a series of events, each carrying a small piece of the overall response.

Figure: Claude replies to "What is quantum computing?" with an initial response, then the events "Quantum", "computing", and "is".

Your server can forward these text chunks to your client application as they arrive, so users watch the response build up piece by piece (a chunk may hold part of a word or several words). All of these events belong to a single request to Claude.
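How you forward the chunks is up to you. One common choice, assumed here rather than required, is server-sent events (SSE). In this minimal sketch, the to_sse helper, the {"text": ...} payload shape, and the "done" event name are all hypothetical.

```python
import json


def to_sse(chunks):
    """Hypothetical helper: wrap each text chunk in an SSE frame."""
    for chunk in chunks:
        # Assumed payload shape; JSON escapes newlines inside the chunk
        payload = json.dumps({"text": chunk})
        yield f"data: {payload}\n\n"  # A blank line ends each SSE frame
    # Assumed event name telling the client the reply is finished
    yield "event: done\ndata: {}\n\n"


frames = list(to_sse(["Quantum", " computing", " is"]))
print(frames[0], end="")  # data: {"text": "Quantum"}
```

Encoding each chunk as JSON keeps a newline in Claude's text from being mistaken for the end of a frame.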

Understanding Stream Events

When you enable streaming, Claude sends back several types of events:

  • MessageStart - A new message is being sent
  • ContentBlockStart - Start of a new block containing text, tool use, or other content
  • ContentBlockDelta - Chunks of the actual generated text
  • ContentBlockStop - The current content block has been completed
  • MessageDelta - The current message is complete
  • MessageStop - End of information about the current message

Figure: The stream event types listed above arriving in order from Claude, with ContentBlockDelta repeated three times.

The ContentBlockDelta events carry the generated text you'll want to display to users.
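The sequence above can be sketched with hand-written sample events. They are trimmed to the fields this example reads (real events carry more), and collect_text_blocks is a hypothetical helper, not part of the SDK.

```python
# Hand-written sample events, trimmed to the fields used below
events = [
    {"type": "message_start"},
    {"type": "content_block_start", "index": 0},
    {"type": "content_block_delta", "index": 0,
     "delta": {"type": "text_delta", "text": "Quantum"}},
    {"type": "content_block_delta", "index": 0,
     "delta": {"type": "text_delta", "text": " computing"}},
    {"type": "content_block_delta", "index": 0,
     "delta": {"type": "text_delta", "text": " is"}},
    {"type": "content_block_stop", "index": 0},
    {"type": "message_delta", "delta": {"stop_reason": "end_turn"}},
    {"type": "message_stop"},
]


def collect_text_blocks(events):
    """Hypothetical helper: join the text deltas of each content block."""
    blocks = {}
    for event in events:
        if event["type"] == "content_block_start":
            blocks[event["index"]] = []  # Open a buffer for the new block
        elif (event["type"] == "content_block_delta"
              and event["delta"]["type"] == "text_delta"):
            blocks[event["index"]].append(event["delta"]["text"])
    return {index: "".join(parts) for index, parts in blocks.items()}


print(collect_text_blocks(events))  # {0: 'Quantum computing is'}
```

Keying on the block index keeps content separate when a message contains more than one block.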

Basic Streaming Implementation

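To enable streaming, add stream=True to your messages.create call. The setup lines here are assumptions added so the example runs on its own: the CLAUDE_MODEL environment variable name and the body of add_user_message may differ from your own setup.

python
import os

from anthropic import Anthropic

client = Anthropic()  # Reads ANTHROPIC_API_KEY from the environment
model = os.environ["CLAUDE_MODEL"]  # Assumed variable name: set it to your model ID

def add_user_message(messages, text):
    # Assumed helper body: append a user turn to the conversation
    messages.append({"role": "user", "content": text})

messages = []
add_user_message(messages, "Write a 1 sentence description of a fake database")

stream = client.messages.create(
    model=model,
    max_tokens=1000,
    messages=messages,
    stream=True  # Return an iterable of events instead of a single message
)

for event in stream:
    print(event)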

Figure: Notebook output for the streaming code above, starting with a RawMessageStartEvent and then a RawContentBlockStartEvent.
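Printing every event is handy for inspection, but an app usually branches on event.type. Here is a minimal sketch: show_stream is a hypothetical helper, and the SimpleNamespace objects are stand-ins for the SDK's event objects so the example runs without an API key.

```python
from types import SimpleNamespace as NS


def show_stream(stream):
    """Hypothetical helper: print text as it arrives, return the stop reason."""
    stop_reason = None
    for event in stream:
        if event.type == "content_block_delta" and event.delta.type == "text_delta":
            print(event.delta.text, end="", flush=True)
        elif event.type == "message_delta":
            stop_reason = event.delta.stop_reason
    return stop_reason


# Stand-in events; in real code, pass the stream from messages.create
sample = [
    NS(type="message_start"),
    NS(type="content_block_delta", delta=NS(type="text_delta", text="A fake")),
    NS(type="content_block_delta", delta=NS(type="text_delta", text=" database")),
    NS(type="message_delta", delta=NS(stop_reason="end_turn")),
    NS(type="message_stop"),
]
reason = show_stream(sample)  # Prints: A fake database
```

A stop reason of "max_tokens" would mean the reply was cut off by the max_tokens limit.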

Simplified Text Streaming

Rather than parsing events yourself, you can use the SDK's messages.stream helper, whose text_stream iterator yields only the text content:

python
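# Reuses client, model, and messages from the previous example
with client.messages.stream(
    model=model,
    max_tokens=1000,
    messages=messages
) as stream:
    for text in stream.text_stream:
        # flush=True shows each chunk immediately instead of buffering it
        print(text, end="", flush=True)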

This approach skips every event except the text deltas, which is usually all you need to display a response to users.
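On a server, one option is to wrap this loop in a generator so your response handler can pull chunks as they arrive. In this sketch, generate_reply is a hypothetical name, the model ID is a placeholder, and a MagicMock stands in for the real client so it runs offline.

```python
from unittest.mock import MagicMock


def generate_reply(client, model, messages):
    """Hypothetical helper: yield text chunks from a streamed reply."""
    with client.messages.stream(
        model=model,
        max_tokens=1000,
        messages=messages
    ) as stream:
        # The stream stays open while the caller iterates
        yield from stream.text_stream


# Stand-in client with made-up chunks; use Anthropic() in real code
client = MagicMock()
fake_stream = client.messages.stream.return_value.__enter__.return_value
fake_stream.text_stream = iter(["A fake", " database"])

messages = [{"role": "user", "content": "Describe a fake database"}]
chunks = list(generate_reply(client, "placeholder-model", messages))
print(chunks)  # ['A fake', ' database']
```

Yielding from inside the with block matters: returning the iterator instead would close the stream before the caller reads it.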

Getting the Complete Message

Streaming individual chunks improves the user experience, but you often need the complete message for storage or further processing. Once the loop finishes, get_final_message returns the assembled message:

python
with client.messages.stream(
    model=model,
    max_tokens=1000,
    messages=messages
) as stream:
    for text in stream.text_stream:
        # Send each chunk to your client
        pass

    # Get the complete message for database storage
    final_message = stream.get_final_message()

From a single request, you get real-time streaming for users and a complete message object for your application logic.
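One way to combine both steps is sketched here. The stream_and_record function and its send callback are hypothetical, the model ID is a placeholder, and a MagicMock with made-up content stands in for the real client.

```python
from types import SimpleNamespace as NS
from unittest.mock import MagicMock


def stream_and_record(client, model, messages, send):
    """Hypothetical helper: forward chunks, then record the full reply."""
    with client.messages.stream(
        model=model,
        max_tokens=1000,
        messages=messages
    ) as stream:
        for text in stream.text_stream:
            send(text)  # Assumed callback that pushes a chunk to your client
        final_message = stream.get_final_message()

    # Record the whole response, thinking blocks included
    messages.append({"role": "assistant", "content": final_message.content})
    return final_message


# Stand-in client with made-up content; use Anthropic() in real code
client = MagicMock()
fake = client.messages.stream.return_value.__enter__.return_value
fake.text_stream = iter(["A fake", " database"])
fake.get_final_message.return_value = NS(
    content=[NS(type="text", text="A fake database")]
)

sent = []
history = [{"role": "user", "content": "Describe a fake database"}]
stream_and_record(client, "placeholder-model", history, sent.append)
print(history[-1])  # {'role': 'assistant', 'content': [namespace(type='text', text='A fake database')]}
```

Appending the assistant turn keeps the conversation history ready for the next request.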