Routing workflows solve a common problem in AI applications: different types of user requests need to be handled differently. Instead of using a one-size-fits-all prompt, you can categorize incoming requests and route each one to a specialized processing pipeline.

The Problem with Generic Prompts

Consider a social media marketing tool that generates video scripts from user topics. A user might enter "programming" or "surfing" as their topic, but these should produce very different types of content:

[Figure: Timed video scripts for the topics Programming and Surfing. One explains Python functions, the other celebrates surfing.]

Programming topics call for educational content with clear explanations and definitions. Surfing topics work better with entertainment-focused scripts that emphasize excitement and visual appeal. A single generic prompt has to compromise between these styles, so it is unlikely to serve either one well.

Setting Up Content Categories

The first step is defining the different types of content your application might need to generate. You might categorize requests into genres like:

  • Entertainment - High-energy, culturally relevant content with trendy language
  • Educational - Clear, engaging explanations with relatable examples
  • Comedy - Sharp, unexpected content with clever observations and timing
  • Personal vlog - Authentic, intimate content with conversational storytelling
  • Reviews - Decisive, experience-based content highlighting strengths and weaknesses
  • Storytelling - Immersive content using vivid details and emotional connection

[Figure: Table pairing each of the six video genres above with a full script generation prompt containing a "TOPIC" placeholder.]

Each category gets its own specialized prompt template. For example, the educational prompt might ask Claude to "develop a clear, engaging script that transforms complex information into digestible insights using relatable examples and thought-provoking questions."
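
One simple way to organize these templates is a lookup table keyed by category. The sketch below assumes a "TOPIC" placeholder in each template. Only the educational instruction is quoted from this lesson; the other templates are illustrative wording based on the genre descriptions, and the names PROMPT_TEMPLATES and build_script_prompt are hypothetical.

```python
# Hypothetical templates keyed by category. Only the educational instruction is
# quoted from the lesson; the rest is assumed wording based on the genre list.
PROMPT_TEMPLATES = {
    "Entertainment": (
        "Write a high-energy, culturally relevant video script about TOPIC "
        "using trendy language."
    ),
    "Educational": (
        "For a video about TOPIC, develop a clear, engaging script that "
        "transforms complex information into digestible insights using "
        "relatable examples and thought-provoking questions."
    ),
    "Comedy": (
        "Write a sharp, unexpected video script about TOPIC with clever "
        "observations and timing."
    ),
    "Personal vlog": (
        "Write an authentic, intimate video script about TOPIC with "
        "conversational storytelling."
    ),
    "Reviews": (
        "Write a decisive, experience-based review script about TOPIC that "
        "highlights strengths and weaknesses."
    ),
    "Storytelling": (
        "Write an immersive video script about TOPIC using vivid details "
        "and emotional connection."
    ),
}


def build_script_prompt(category: str, topic: str) -> str:
    """Pick the template for a category and fill in the user's topic."""
    # An unknown category raises KeyError instead of silently using the wrong style.
    return PROMPT_TEMPLATES[category].replace("TOPIC", topic)


print(build_script_prompt("Educational", "Python functions"))
```

Keeping the templates in one table means that adding or rewording a genre does not require touching the code that fills them in.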

How Routing Works in Practice

The routing process happens in two steps:

  1. Categorization - Send the user's topic to Claude with a request to categorize it into one of your predefined genres
  2. Specialized Processing - Use the category result to select the appropriate prompt template and generate content

[Figure: The server sends the categorization prompt below as a user message, and Claude returns the assistant message "Educational".]

For example, if a user enters "Python functions" as their topic, you'd first ask Claude to categorize it:

Categorize the topic of a video into one of the listed categories:
<topic>Python functions</topic>

<categories>
- Educational
- Entertainment
- Comedy
- Personal vlog
- Reviews
- Storytelling
</categories>

Claude responds with "Educational", so you then use the educational prompt template to generate the actual script content.
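
The categorization step could look something like this in code. It is a minimal sketch, assuming a hypothetical ask_claude function that sends one user message and returns Claude's reply as text; here a stub stands in for it. The "Reply with the category name only." line and the reply cleanup are additions for illustration, not part of the original prompt.

```python
from typing import Callable

CATEGORIES = [
    "Educational",
    "Entertainment",
    "Comedy",
    "Personal vlog",
    "Reviews",
    "Storytelling",
]


def build_categorization_prompt(topic: str) -> str:
    """Build the categorization prompt for a user-supplied topic."""
    options = "\n".join(f"- {name}" for name in CATEGORIES)
    return (
        "Categorize the topic of a video into one of the listed categories:\n"
        f"<topic>{topic}</topic>\n\n"
        f"<categories>\n{options}\n</categories>\n\n"
        # Assumed extra instruction that makes the reply easier to parse.
        "Reply with the category name only."
    )


def parse_category(reply: str) -> str:
    """Map a reply to a known category, ignoring case, quotes, and periods at the ends."""
    cleaned = reply.strip().strip(".\"'").casefold()
    for name in CATEGORIES:
        if name.casefold() == cleaned:
            return name
    raise ValueError(f"Unexpected category: {reply!r}")


def categorize(topic: str, ask_claude: Callable[[str], str]) -> str:
    """Run the categorization call. ask_claude is a hypothetical API wrapper."""
    return parse_category(ask_claude(build_categorization_prompt(topic)))


# A stub that always answers "Educational" replaces the real API call.
print(categorize("Python functions", lambda prompt: "Educational"))  # Educational
```

Validating the reply matters because the next step uses it as a lookup key. An unexpected answer is better caught here, where you can retry or fall back to a default category.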

[Figure: The server sends the educational prompt about Python functions to Claude, which replies with a placeholder educational script.]

Routing Workflow Architecture

A routing workflow follows this pattern:

[Figure: Diagram of a router that sends the user input to only one of three paths, each of which can be a workflow, a prompt, a set of tools, etc.]

  • User input goes to a router component first
  • The router categorizes the request using an initial Claude call
  • Based on the category, the input gets forwarded to one specific processing pipeline
  • Each pipeline can have its own workflow, prompts, or tools optimized for that category

The key insight is that the user input goes to only one specialized pipeline, not all of them. Because each pipeline sees a single type of request, it can be tuned for that use case without compromising on the others.
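
This architecture can be sketched as a dispatch table that maps each category to a pipeline function. The three pipelines, their prompts, and the ask callable (which would wrap a call to Claude) are all hypothetical. The educational pipeline makes two calls while the others make one, to show that pipelines do not need to share the same shape.

```python
from typing import Callable

# Assumed interface: send one prompt to Claude, get the reply text back.
Ask = Callable[[str], str]


def educational_pipeline(topic: str, ask: Ask) -> str:
    """Hypothetical two-step pipeline: outline first, then the script."""
    outline = ask(f"Outline the key concepts of {topic}.")
    return ask(f"Turn this outline into an educational video script:\n{outline}")


def entertainment_pipeline(topic: str, ask: Ask) -> str:
    """Hypothetical single-prompt pipeline."""
    return ask(f"Write a high-energy video script about {topic}.")


def reviews_pipeline(topic: str, ask: Ask) -> str:
    """Hypothetical single-prompt pipeline."""
    return ask(f"Write a review script covering strengths and weaknesses of {topic}.")


PIPELINES = {
    "Educational": educational_pipeline,
    "Entertainment": entertainment_pipeline,
    "Reviews": reviews_pipeline,
}


def route(topic: str, ask: Ask) -> str:
    """Categorize the topic, then forward it to exactly one pipeline."""
    options = ", ".join(PIPELINES)
    category = ask(
        f"Categorize the video topic <topic>{topic}</topic> as one of: "
        f"{options}. Reply with the category name only."
    ).strip()
    if category not in PIPELINES:
        raise ValueError(f"Unexpected category: {category!r}")
    return PIPELINES[category](topic, ask)


# Stub that records every prompt and returns canned replies.
sent_prompts = []


def fake_ask(prompt: str) -> str:
    sent_prompts.append(prompt)
    return "Educational" if prompt.startswith("Categorize") else "generated text"


print(route("Python functions", fake_ask))  # generated text
print(len(sent_prompts))  # 3: one routing call plus two educational calls
```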

When to Use Routing

Routing workflows work well when:

  • Your application handles diverse types of requests that need different approaches
  • You can clearly define categories that cover your use cases
  • Claude can handle the categorization step reliably
  • The gain in output quality from specialized processing outweighs the added latency and cost of the extra routing call

This pattern is especially valuable for customer service bots, content generation tools, and any application where the "right" response depends heavily on understanding the type of request being made.
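
One way to check the reliability and overhead conditions for your own application is to run the router on a small hand-labeled set of topics. The sketch below assumes a router function that takes a topic and returns a category name. The labeled topics, the stub router, and the evaluate_router helper are made up for illustration, so the numbers say nothing about how Claude performs.

```python
import time
from typing import Callable


def evaluate_router(router: Callable[[str], str], labeled: list) -> dict:
    """Measure routing accuracy and average time per routing call."""
    if not labeled:
        raise ValueError("Need at least one labeled topic")
    misses = []
    start = time.perf_counter()
    for topic, expected in labeled:
        predicted = router(topic)
        if predicted != expected:
            misses.append((topic, expected, predicted))
    elapsed = time.perf_counter() - start
    return {
        "accuracy": (len(labeled) - len(misses)) / len(labeled),
        "seconds_per_call": elapsed / len(labeled),
        "misses": misses,
    }


# Hypothetical (topic, expected category) pairs.
LABELED_TOPICS = [
    ("Python functions", "Educational"),
    ("Surfing", "Entertainment"),
    ("New phone hands-on", "Reviews"),
    ("A day in my life", "Personal vlog"),
]


def stub_router(topic: str) -> str:
    """Stand-in for a Claude call: fixed answers, defaulting to Entertainment."""
    answers = {"Python functions": "Educational", "New phone hands-on": "Reviews"}
    return answers.get(topic, "Entertainment")


report = evaluate_router(stub_router, LABELED_TOPICS)
print(report["accuracy"])  # 0.75
```

The list of misses is often the most useful output, since repeated confusion between two categories may mean their definitions overlap.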