Prompt caching in Claude stores the computational work done on your messages so it can be reused in follow-up requests. This makes those requests faster and cheaper, but only when they begin with content identical to what was cached.

The process is straightforward: your initial request writes its processing work to the cache, and follow-up requests read from that cache instead of reprocessing the same content. By default, the cache lives for 5 minutes, so the feature only helps if you resend the same content within that window, as many applications do. If you need longer, a 1-hour cache duration is also available at a higher cache-write price.
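
The write-then-read cycle can be pictured with a toy model. This is a minimal sketch rather than the real service: ToyPromptCache, its send method, and the request times are hypothetical, and it assumes that each cache read restarts the lifetime.

```python
# Toy model of cache lifetime. All names here are hypothetical.
FIVE_MINUTES = 5 * 60
ONE_HOUR = 60 * 60


class ToyPromptCache:
    def __init__(self, ttl_seconds):
        self.ttl_seconds = ttl_seconds
        self.expires_at = {}  # content -> expiry time in seconds

    def send(self, content, now):
        """Return "read" if the content is still cached, otherwise "write"."""
        hit = now < self.expires_at.get(content, float("-inf"))
        # Assumption: a read restarts the lifetime, just as a write starts it.
        self.expires_at[content] = now + self.ttl_seconds
        return "read" if hit else "write"


# The same prompt is sent at 0, 2, and 15 minutes.
request_times = [0, 120, 900]

short_cache = ToyPromptCache(FIVE_MINUTES)
long_cache = ToyPromptCache(ONE_HOUR)
short_results = [short_cache.send("same prompt", t) for t in request_times]
long_results = [long_cache.send("same prompt", t) for t in request_times]

print(short_results)  # ['write', 'read', 'write']
print(long_results)   # ['write', 'read', 'read']
```

In this model, the 13-minute gap before the third request outlasts the 5-minute cache but not the 1-hour one.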

Cache Breakpoints

Caching isn't enabled automatically: you need to add cache breakpoints to specific blocks in your messages. Here's how it works:

  • Work done on messages is not cached automatically
  • You must manually add a 'cache breakpoint' to a block
  • Work done for everything up to and including the breakpoint will be cached
  • Cache will only be used on follow-up requests if the content up to and including the breakpoint is identical

[Figure: A user message with a long prompt text block and a cache_control field set to type "ephemeral", the cache breakpoint.]

To add a cache breakpoint, you need to use the longhand form for writing text blocks instead of the shorthand:

[Figure: Shorthand user_message with content "Hi there!" next to the longhand form, a text block plus cache_control type "ephemeral".]

The shorthand form has no place for the cache_control field, so you must use the longhand form and set cache_control to {"type": "ephemeral"}.
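
A minimal sketch of the two forms side by side, assuming messages are plain dictionaries with role and content keys and that text blocks use type and text keys. The to_cached_message helper is hypothetical.

```python
# Shorthand: content is a bare string, so there is nowhere to put cache_control.
shorthand = {"role": "user", "content": "Hi there!"}

# Longhand: content is a list of blocks, and a block can carry cache_control.
# Assumption: the role/content and type/text key names.
longhand = {
    "role": "user",
    "content": [
        {
            "type": "text",
            "text": "Hi there!",
            "cache_control": {"type": "ephemeral"},
        }
    ],
}


def to_cached_message(message):
    """Hypothetical helper: expand a shorthand message and add a breakpoint."""
    block = {
        "type": "text",
        "text": message["content"],
        "cache_control": {"type": "ephemeral"},
    }
    return {"role": message["role"], "content": [block]}


print(to_cached_message(shorthand) == longhand)  # True
```

"Hi there!" only shows the shape here; a prompt this short would not actually be cached.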

How Cache Breakpoints Work

When you place a cache breakpoint in a message, Claude caches all the processing work up to and including that breakpoint. Content after the breakpoint is processed normally without caching.

[Figure: Work to process the "Summarize this" block with the breakpoint is cached, while the later "Focus on" block is not.]

For a follow-up request to use the cache, its content must be identical up to and including the breakpoint. Even a small change in that range, like adding the word "please", misses the cache and forces Claude to reprocess that content.
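
One way to reason about this rule is to cut each request off at its breakpoint and compare what remains. The sketch below is a local approximation of that check, not Claude's own matching logic; the helper names and prompt text are hypothetical.

```python
def cached_prefix(blocks):
    """Hypothetical helper: blocks up to and including the last breakpoint."""
    marked = [i for i, block in enumerate(blocks) if "cache_control" in block]
    return blocks[: marked[-1] + 1] if marked else []


def build_blocks(first, second):
    """Hypothetical helper: two text blocks, with a breakpoint on the first."""
    return [
        {"type": "text", "text": first, "cache_control": {"type": "ephemeral"}},
        {"type": "text", "text": second},
    ]


original = build_blocks("Summarize this report.", "Focus on costs.")
changed_after = build_blocks("Summarize this report.", "Focus on risks.")
changed_before = build_blocks("Please summarize this report.", "Focus on costs.")

# An edit after the breakpoint leaves the cached prefix unchanged.
print(cached_prefix(original) == cached_prefix(changed_after))   # True
# Adding "please" inside the cached range changes the prefix.
print(cached_prefix(original) == cached_prefix(changed_before))  # False
```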

[Figure: The breakpoint sits in the last user message, so Claude's work on the earlier user and assistant messages is cached too.]

Cross-Message Caching

The content cached by a single breakpoint can span multiple messages and message types. If you place a breakpoint in a later message, all previous messages (user, assistant, etc.) are included in the cached content.

[Figure: The breakpoint sits on the last user message, "Focus the summary on", so Claude reads cached work for all three messages.]

This is particularly useful for conversations where you want to cache the entire context up to a certain point.
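
As a rough sketch of that pattern, the hypothetical helper below marks the final block of the last message, which puts the whole conversation inside the cached range. It assumes each message's content is either a string or a list of blocks, and the message text is made up.

```python
import copy


def with_breakpoint_on_last(messages):
    """Hypothetical helper: return a copy with a breakpoint on the final block."""
    marked = copy.deepcopy(messages)
    last = marked[-1]
    # Expand shorthand content into the longhand form so it can hold the field.
    if isinstance(last["content"], str):
        last["content"] = [{"type": "text", "text": last["content"]}]
    last["content"][-1]["cache_control"] = {"type": "ephemeral"}
    return marked


# Illustrative three-message conversation.
history = [
    {"role": "user", "content": "Summarize this report."},
    {"role": "assistant", "content": "The report covers costs and risks."},
    {"role": "user", "content": "Focus the summary on costs."},
]

outgoing = with_breakpoint_on_last(history)
print(outgoing[-1]["content"][-1]["cache_control"])  # {'type': 'ephemeral'}
```

Working on a copy keeps the stored history free of markers, so old breakpoints don't pile up as the conversation grows.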

System Prompts and Tools

You're not limited to text blocks. Cache breakpoints can also be added to:

  • System prompts
  • Tool definitions
  • Image blocks
  • Tool use and tool result blocks

[Figure: A cache_control field set to type "ephemeral" in the last tool definition and in the system prompt block, caching both.]

System prompts and tool definitions are excellent candidates for caching since they rarely change between requests. This is often where you'll get the most benefit from prompt caching.
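
A minimal sketch of a request body with breakpoints on the last tool and on the system prompt. The tools and prompt text are hypothetical, and the model ID, max_tokens value, and input_schema layout are assumptions to check against the current API reference.

```python
city_schema = {
    "type": "object",
    "properties": {"city": {"type": "string"}},
    "required": ["city"],
}

# Hypothetical tools. The breakpoint on the last one covers every tool before it.
tools = [
    {
        "name": "get_weather",
        "description": "Get the current weather for a city.",
        "input_schema": city_schema,
    },
    {
        "name": "get_local_time",
        "description": "Get the local time for a city.",
        "input_schema": city_schema,
        "cache_control": {"type": "ephemeral"},
    },
]

# The system prompt also needs the longhand block form to carry a breakpoint.
system = [
    {
        "type": "text",
        "text": "You are a travel assistant.",  # placeholder for a long prompt
        "cache_control": {"type": "ephemeral"},
    }
]

request = {
    "model": "claude-haiku-4-5",  # assumption: model ID for Claude Haiku 4.5
    "max_tokens": 1024,           # assumption: arbitrary output limit
    "tools": tools,
    "system": system,
    "messages": [{"role": "user", "content": "What time is it in Lisbon?"}],
}

breakpoint_count = sum("cache_control" in item for item in tools + system)
print(breakpoint_count)  # 2
```

The user message carries no breakpoint, so it can change on every call without disturbing the cached tools and system prompt.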

Cache Ordering

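Behind the scenes, Claude processes your request components in a specific order: tools first, then the system prompt, then messages. Because a breakpoint caches everything up to and including itself, a breakpoint in the system prompt also covers the tools, and changing a tool invalidates the cached work for everything after it.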

[Figure: Tool 3 is the cache breakpoint in Request 1, above the system prompt and messages; Request 2 shows only Tool 1 to Tool 3.]
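
The effect of this ordering can be sketched by laying a request out as one flat list. This is a simplified model in which string labels stand in for real blocks, and both helper functions are hypothetical.

```python
def processing_order(tools, system, messages):
    """Hypothetical helper: tools first, then system prompt, then messages."""
    return tools + system + messages


def survives(old, new, breakpoint_label):
    """Hypothetical helper: True if both requests match through the breakpoint."""
    end = old.index(breakpoint_label) + 1
    return old[:end] == new[:end]


tools = ["Tool 1", "Tool 2", "Tool 3"]
base = processing_order(tools, ["System prompt"], ["User message"])
edited_system = processing_order(tools, ["Edited system prompt"], ["User message"])
edited_tool = processing_order(
    ["Edited tool 1", "Tool 2", "Tool 3"], ["System prompt"], ["User message"]
)

# The system prompt comes after the tools, so a Tool 3 breakpoint ignores it.
print(survives(base, edited_system, "Tool 3"))       # True
# The tools come before the system prompt, so editing one breaks that breakpoint.
print(survives(base, edited_tool, "System prompt"))  # False
```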

You can add up to four cache breakpoints per request. For example, you might cache your tools, then add another breakpoint partway through your conversation history. If the conversation later changes but the tools don't, the cached work for the tools can still be reused.

[Figure: Cache breakpoints in Request 1 at Tool 3 and an assistant message; Request 2 repeats Tools 1 to 3 and the Tool 3 breakpoint.]
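
A rough sketch of why several breakpoints help, assuming a follow-up request reuses the longest prefix that still matches at one of the earlier breakpoints. The function and labels are hypothetical, and the real lookup may differ in its details.

```python
MAX_BREAKPOINTS = 4


def reusable_blocks(previous, current, breakpoints):
    """Hypothetical helper: count leading blocks that could be read from cache."""
    if len(breakpoints) > MAX_BREAKPOINTS:
        raise ValueError("at most four breakpoints are allowed")
    best = 0
    # Assumption: the longest prefix that matches at a breakpoint is reused.
    for index in sorted(breakpoints):
        if previous[: index + 1] == current[: index + 1]:
            best = index + 1
    return best


request_1 = ["Tool 1", "Tool 2", "Tool 3", "System", "User 1", "Assistant 1", "User 2"]
breakpoints = [2, 5]  # positions of Tool 3 and Assistant 1

same_history = request_1[:6] + ["Different user 2"]
new_conversation = request_1[:4] + ["Different user 1"]

print(reusable_blocks(request_1, same_history, breakpoints))      # 6
print(reusable_blocks(request_1, new_conversation, breakpoints))  # 3
```

With only the later breakpoint, the new conversation would reuse nothing in this model; the earlier one acts as a fallback for the tools.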

Minimum Content Length

There's a minimum length for caching, and it depends on the model. For Claude Haiku 4.5, the model this course uses, content must be at least 4,096 tokens long to be cached. This minimum applies to the combined length of everything up to and including the breakpoint, not to individual blocks.
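
A small worked sketch of that arithmetic, using made-up token counts: no single part reaches 4,096 tokens, but the running total does by the time it includes the messages.

```python
from itertools import accumulate

MIN_TOKENS = 4096  # Claude Haiku 4.5 minimum

# Hypothetical token counts, listed in processing order.
parts = {"tools": 1500, "system": 2000, "messages": 800}

# A breakpoint at each part covers that part plus everything before it.
totals = dict(zip(parts, accumulate(parts.values())))
long_enough = {name: total >= MIN_TOKENS for name, total in totals.items()}

print(totals)       # {'tools': 1500, 'system': 3500, 'messages': 4300}
print(long_enough)  # {'tools': False, 'system': False, 'messages': True}
```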

A message like "Hi there!" is far too short to be cached, while a long prompt can reach the minimum. Content under the minimum is simply processed without caching, and no error comes back. To spot this, check the response's usage field: cache_creation_input_tokens and cache_read_input_tokens will both be 0.
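
A minimal sketch of that check, assuming the usage data is available as a dictionary. The cache_status helper is hypothetical, and the sample numbers are illustrative rather than real API output.

```python
def cache_status(usage):
    """Hypothetical helper: describe what the cache did for one response."""
    written = usage.get("cache_creation_input_tokens", 0)
    read = usage.get("cache_read_input_tokens", 0)
    if written and read:
        return "read and write"  # reused a prefix and cached new content after it
    if written:
        return "write"
    if read:
        return "read"
    return "not cached"  # for example, the content was under the minimum


# Illustrative values only.
first_call = {"cache_creation_input_tokens": 5000, "cache_read_input_tokens": 0}
follow_up = {"cache_creation_input_tokens": 0, "cache_read_input_tokens": 5000}
too_short = {"cache_creation_input_tokens": 0, "cache_read_input_tokens": 0}

print(cache_status(first_call))  # write
print(cache_status(follow_up))   # read
print(cache_status(too_short))   # not cached
```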

The key to effective prompt caching is identifying which parts of your requests stay the same across calls and placing breakpoints at the end of those parts, so reuse stays high and invalidation stays rare.