Now that we have our evaluation dataset ready, it's time to build the core evaluation pipeline. This involves taking each test case, merging it with our prompt, feeding it to Claude, and then grading the results.

[Figure: a prompt with a question placeholder, three test questions such as "What's 2+2?", and Claude's replies such as "2 + 2 = 4".]

The same steps repeat for every test case in the dataset: fill the prompt template with the test case, send the finished prompt to Claude, and pass Claude's output to a grader that assigns it a score.

Building the Core Functions

The evaluation pipeline consists of three functions, each with a single responsibility: run_prompt, run_test_case, and run_eval. Let's start with the simplest one, which handles an individual prompt.

The run_prompt Function

This function merges a test case into our prompt template, sends the result to Claude, and returns Claude's response:

python
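def run_prompt(test_case):
    """Merges the prompt and test case input, then returns Claude's output"""
    # Insert this test case's task into the prompt template
    prompt = f"""
Please solve the following task:

{test_case["task"]}
"""

    # add_user_message and chat are helpers defined outside this snippet.
    # A fresh message list keeps each test case independent of the others.
    messages = []
    add_user_message(messages, prompt)
    output = chat(messages)
    return output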

Right now, we're keeping the prompt extremely simple. We're not including any formatting instructions, so Claude will likely return more verbose output than we need. We'll refine this later as we iterate on our prompt design.
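
To see what run_prompt actually sends, here's a minimal sketch that runs without an API key. The add_user_message and chat helpers aren't defined in this section, so both versions here are assumptions: add_user_message is assumed to append a role/content dictionary, and chat is a fake that records its input and returns a canned reply. The sent list is a hypothetical addition for inspection only.

```python
sent = []  # Hypothetical: records each message list handed to the fake chat


def add_user_message(messages, text):
    # Assumption: the real helper appends a role/content dict in place
    messages.append({"role": "user", "content": text})


def chat(messages):
    # Hypothetical stand-in for the real helper; makes no API call
    sent.append(messages)
    return "stubbed reply"


def run_prompt(test_case):
    """Merges the prompt and test case input, then returns the reply"""
    prompt = f"""
Please solve the following task:

{test_case["task"]}
"""
    messages = []
    add_user_message(messages, prompt)
    return chat(messages)


output = run_prompt({"task": "What's 2+2?"})

# Show the merged prompt exactly as chat received it, then the canned reply
print(sent[0][0]["content"])
print(output)  # prints "stubbed reply"
```

Printing the merged prompt like this is a cheap way to catch template mistakes before paying for real API calls.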

The run_test_case Function

This function orchestrates running a single test case and grading the result:

python
def run_test_case(test_case):
    """Calls run_prompt, then grades the result"""
    output = run_prompt(test_case)
    
    # TODO - Grading
    score = 10
    
    return {
        "output": output,
        "test_case": test_case,
        "score": score
    }

For now, we're using a hardcoded score of 10. The grading logic is where we'll spend significant time in upcoming sections, but this placeholder lets us test the overall pipeline.
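
One possible way to make the placeholder easy to replace is to pass the grading step in as a function. The sketch below assumes a hypothetical grader parameter, two hypothetical graders (placeholder_grader and contains_four), and a stubbed run_prompt. It also shows the placeholder's limitation: a useless answer still earns a 10.

```python
def run_prompt(test_case):
    # Hypothetical stub: always returns an unhelpful answer
    return "I'm not sure."


def placeholder_grader(test_case, output):
    # Same behavior as the hardcoded score: ignores the output entirely
    return 10


def contains_four(test_case, output):
    # Hypothetical toy check, only meaningful for the "2+2" task
    return 10 if "4" in output else 0


def run_test_case(test_case, grader=placeholder_grader):
    """Calls run_prompt, then scores the output with the given grader"""
    # Assumption: a grader takes (test_case, output) and returns a number
    output = run_prompt(test_case)
    score = grader(test_case, output)
    return {"output": output, "test_case": test_case, "score": score}


case = {"task": "What's 2+2?"}
placeholder_result = run_test_case(case)
checked_result = run_test_case(case, grader=contains_four)

print(placeholder_result["score"])  # prints 10
print(checked_result["score"])  # prints 0
```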

The run_eval Function

This function coordinates the entire evaluation process:

python
def run_eval(dataset):
    """Calls run_test_case on each case in the dataset and collects the results"""
    results = []
    
    for test_case in dataset:
        result = run_test_case(test_case)
        results.append(result)
    
    return results

This function processes every test case in our dataset and collects all the results into a single list.
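
A quick dry run can confirm that the loop produces one result per test case, in the same order as the dataset. This is a rough sketch: run_test_case is replaced by a hypothetical stub, and the last two tasks are made-up examples rather than entries from our real dataset.

```python
def run_test_case(test_case):
    # Hypothetical stub: echoes the task instead of calling Claude
    output = f"reply to: {test_case['task']}"
    return {"output": output, "test_case": test_case, "score": 10}


def run_eval(dataset):
    """Calls run_test_case on each case and collects the results"""
    results = []
    for test_case in dataset:
        results.append(run_test_case(test_case))
    return results


# Assumption: illustrative tasks standing in for the real dataset
dataset = [
    {"task": "What's 2+2?"},
    {"task": "What's 3+5?"},
    {"task": "What's 10-7?"},
]
results = run_eval(dataset)

# Results line up with the dataset by position, so zip pairs them correctly
for test_case, result in zip(dataset, results):
    print(test_case["task"], "->", result["output"])
```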

Running the Evaluation

To execute our evaluation pipeline, we load our dataset and run it through our functions:

python
import json

# Load the list of test cases from disk
with open("dataset.json", "r") as f:
    dataset = json.load(f)

results = run_eval(dataset)

Expect this to take some time. run_eval sends one request at a time and waits for each response, so even with Claude Haiku a full dataset can take around 30 seconds to process. We'll cover optimization techniques later.
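
Because a run is slow, it may be worth checking the dataset's shape up front and timing the loop. This sketch assumes dataset.json holds a list of objects that each have a "task" key, since that is the field run_prompt reads. The load_dataset helper, the sample tasks, and the 0.01 second delay standing in for an API call are all hypothetical.

```python
import json
import os
import tempfile
import time


def load_dataset(path):
    """Hypothetical helper: loads test cases and fails early if any lack a task"""
    with open(path, "r", encoding="utf-8") as f:
        cases = json.load(f)
    missing = [i for i, case in enumerate(cases) if "task" not in case]
    if missing:
        raise ValueError(f"Test cases missing 'task' at indexes {missing}")
    return cases


def run_eval(dataset):
    results = []
    for test_case in dataset:
        time.sleep(0.01)  # Assumption: stands in for one API round trip
        results.append({"output": "stub", "test_case": test_case, "score": 10})
    return results


# Write a throwaway dataset.json so the example is self-contained
sample = [{"task": "What's 2+2?"}, {"task": "What's 3+5?"}, {"task": "What's 10-7?"}]
with tempfile.TemporaryDirectory() as tmp:
    path = os.path.join(tmp, "dataset.json")
    with open(path, "w", encoding="utf-8") as f:
        json.dump(sample, f)
    dataset = load_dataset(path)

start = time.perf_counter()
results = run_eval(dataset)
elapsed = time.perf_counter() - start
print(f"{len(results)} cases in {elapsed:.2f}s")
```

Since the calls run one after another, the total time is roughly the sum of the individual call times and grows with the size of the dataset.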

Examining the Results

run_eval returns a Python list with one dictionary per test case. Printing it as indented JSON makes it easier to read:

python
print(json.dumps(results, indent=2))

Each result contains three key pieces of information:

  • output: The complete response from Claude
  • test_case: The original test case that was processed
  • score: The evaluation score (currently hardcoded)
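
As a small illustration of that shape, here's a single hand-written result printed the same way. The values are an assumption borrowed from the "What's 2+2?" example, not a real run, and an actual response from Claude would likely be longer.

```python
import json

# Assumption: a hand-written result, not captured from a real evaluation
results = [
    {"output": "2 + 2 = 4", "test_case": {"task": "What's 2+2?"}, "score": 10}
]

# indent=2 puts each key on its own line and nests the test case
formatted = json.dumps(results, indent=2)
print(formatted)
# [
#   {
#     "output": "2 + 2 = 4",
#     "test_case": {
#       "task": "What's 2+2?"
#     },
#     "score": 10
#   }
# ]
```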

Look at the output field in your printed results and you'll see that Claude's responses are quite verbose, because we haven't given it any formatting instructions yet. This is exactly the kind of issue we'll address as we refine our prompts.
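
To put a number on that verbosity, one option is to average the word count across results. This is a minimal sketch: the summarize helper is hypothetical, the two results are made up, and whitespace-separated word count is only a rough proxy for length.

```python
def summarize(results):
    """Hypothetical helper: averages score and output length over all results"""
    count = len(results)
    if count == 0:
        return {"cases": 0, "mean_score": 0.0, "mean_words": 0.0}
    return {
        "cases": count,
        "mean_score": sum(r["score"] for r in results) / count,
        # split() with no argument splits on any run of whitespace
        "mean_words": sum(len(r["output"].split()) for r in results) / count,
    }


# Assumption: invented outputs, one terse (5 words) and one wordy (13 words)
task = {"task": "What's 2+2?"}
results = [
    {"output": "2 + 2 = 4", "test_case": task, "score": 10},
    {
        "output": "Great question! Adding two and two gives four, so the answer is 4.",
        "test_case": task,
        "score": 10,
    },
]

summary = summarize(results)
print(summary)  # {'cases': 2, 'mean_score': 10.0, 'mean_words': 9.0}
```

The mean score stays at 10 until real grading is in place, but mean_words can already show whether a prompt change made the responses shorter.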

[Figure: the eval pipeline with the grader stage highlighted. The three question-and-answer pairs go into a grader and are scored 10, 4, and 9.]

What We've Accomplished

At this point, we've built the core evaluation pipeline: we can take our dataset, process it through Claude, and collect structured results. The major missing piece is the grading system, since the hardcoded score of 10 still needs to be replaced with real evaluation logic.

This loop of prompt, response, and score is the foundation of most AI evaluation systems. It may seem simple, but it covers most of what an eval pipeline actually does. The complexity lies in the details: better prompts, more sophisticated grading, and performance optimizations.

Next, we'll turn to graders, which replace our hardcoded score with a meaningful measure of Claude's performance.