After Claude requests a tool call, you need to execute the function yourself and send the result back. This step completes the tool use workflow by giving Claude the information it asked for.

Running the Tool Function

When Claude responds with a tool use block, you extract the input parameters and call your function. Here's how to access the tool parameters:

python
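# Take the first content block whose type is "tool_use"
tool_use = next(b for b in response.content if b.type == "tool_use")
tool_use.input  # arguments Claude wants passed to the function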

Find the block by its type, not its position. Claude doesn't always write text before the tool use block, so a fixed index such as response.content[1] can raise an IndexError.
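
The difference shows up in a minimal sketch. The SimpleNamespace objects are hypothetical stand-ins for the blocks in response.content, and find_tool_use is a helper name made up for illustration.

```python
from types import SimpleNamespace

# Hypothetical stand-ins for real content blocks
text_block = SimpleNamespace(type="text", text="Let me check the time.")
tool_block = SimpleNamespace(type="tool_use", id="ab3", input={})

with_text = [text_block, tool_block]  # Claude wrote text first
without_text = [tool_block]           # Claude went straight to the tool call


def find_tool_use(content):
    """Hypothetical helper: return the first tool_use block, or None if absent."""
    return next((b for b in content if b.type == "tool_use"), None)


# Searching by type finds the block in both layouts
found_with_text = find_tool_use(with_text)
found_without_text = find_tool_use(without_text)

# A fixed index fails when there is no leading text block
try:
    without_text[1]
    index_failed = False
except IndexError:
    index_failed = True
```

Passing None as the default to next also covers a response with no tool use block at all, where next would otherwise raise StopIteration.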

tool_use.input is a dictionary of the arguments Claude wants to pass to your function. Since your function expects keyword arguments rather than a dictionary, you use Python's unpacking syntax:

python
get_current_datetime(**tool_use.input)

[Figure: Notebook cell running the unpacking call, which returns the time string "14:41:05".]
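
To see what the ** operator does, here is a minimal sketch.

```python
from datetime import datetime


def get_current_datetime(date_format="%Y-%m-%d %H:%M:%S"):
    return datetime.now().strftime(date_format)


# Stand-in for tool_use.input
tool_input = {"date_format": "%H:%M:%S"}

# ** turns each key into a keyword argument, so this call is the same as
# get_current_datetime(date_format="%H:%M:%S")
result = get_current_datetime(**tool_input)

# Without **, the whole dict is bound to date_format and strftime rejects it
try:
    get_current_datetime(tool_input)
    dict_rejected = False
except TypeError:
    dict_rejected = True
```

Unpacking only works when the keys in the dictionary match your function's parameter names.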

Tool Result Block

After running the tool function, you need to send the results back to Claude using a tool result block. This block goes inside a user message and tells Claude what happened when you executed the tool.

[Figure: Example tool result JSON with type "tool_result", content "12:47:13", is_error False, and a matching tool_use_id.]

The tool result block has several important properties:

  • tool_use_id - Must match the id of the tool use block that this result answers
  • content - Output from running your tool, serialized as a string
  • is_error - True if an error occurred while running the tool, False otherwise
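
These properties can be filled in by a small helper. The sketch below assumes JSON is an acceptable way to serialize non-string output; make_tool_result, divide, the IDs, and the error message format are all hypothetical.

```python
import json


def make_tool_result(tool_use_id, func, tool_input):
    """Hypothetical helper: run a tool and wrap the outcome in a tool result block."""
    try:
        output = func(**tool_input)
        # Assumption: non-string output is serialized as JSON
        content = output if isinstance(output, str) else json.dumps(output)
        is_error = False
    except Exception as exc:
        # Report the failure to Claude instead of crashing the request
        content = f"Error: {exc}"
        is_error = True
    return {
        "type": "tool_result",
        "tool_use_id": tool_use_id,
        "content": content,
        "is_error": is_error,
    }


# Hypothetical tool used to show both the success and the error path
def divide(a, b):
    return a / b


ok = make_tool_result("id_1", divide, {"a": 6, "b": 3})      # content is "2.0"
failed = make_tool_result("id_2", divide, {"a": 6, "b": 0})  # is_error is True
```

Sending the error text back lets Claude see what went wrong and explain it to the user or try different arguments.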

Handling Multiple Tool Calls

Claude can request multiple tool calls in a single response. For example, if a user asks "What's 10 + 10 and what's 30 + 30?", Claude might respond with two separate tool use blocks.

[Figure: Claude sends calculator tool use blocks ab3 for 10 + 10 and po9 for 30 + 30; the results return as po9 with output 60, then ab3 with output 20.]

Each tool call gets a unique ID, and each result you send back must carry the ID of the call it answers. The IDs tell Claude which result belongs to which request, even if the results arrive in a different order.

[Figure: Claude returns tool use blocks ab3 for 10 + 10 and po9 for 30 + 30; our server replies with output 60 for po9, then output 20 for ab3.]
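
The calculator example can be sketched as follows. The IDs ab3 and po9 come from the example; the calculator function, its a and b parameters, and the SimpleNamespace blocks are hypothetical stand-ins.

```python
from types import SimpleNamespace


# Hypothetical calculator tool that only adds
def calculator(a, b):
    return a + b


# Stand-ins for the two tool use blocks in Claude's response
content = [
    SimpleNamespace(type="tool_use", id="ab3", input={"a": 10, "b": 10}),
    SimpleNamespace(type="tool_use", id="po9", input={"a": 30, "b": 30}),
]

# Collect every tool use block, not just the first one
tool_uses = [b for b in content if b.type == "tool_use"]

# Run the calls in reverse to mimic results arriving out of order
results = [
    {
        "type": "tool_result",
        "tool_use_id": b.id,  # the ID, not the position, links result to request
        "content": str(calculator(**b.input)),
        "is_error": False,
    }
    for b in reversed(tool_uses)
]

# One user message carries both tool result blocks
result_message = {"role": "user", "content": results}
```

The list holds po9 with "60" first and ab3 with "20" second, and each value is still tied to the right request through tool_use_id.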

Building the Follow-up Request

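Your follow-up request to Claude must include the complete conversation history, including the assistant message that contains the tool use block, plus the new tool result. Once that assistant message is in messages, append the tool result as a user message: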

python
messages.append({
    "role": "user",
    "content": [{
        "type": "tool_result",
        "tool_use_id": tool_use.id,  # links this result to Claude's request
        "content": "15:04:22",       # output of the tool call, hard-coded here
        "is_error": False
    }]
})

The complete message history now contains:

  • Original user message
  • Assistant message with tool use block
  • User message with tool result block
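
Those three messages can be assembled as in this minimal sketch. The tool use block is written out as a plain dictionary, and its ID and empty input are assumptions; in a live conversation the assistant content comes from response.content.

```python
# 1. Original user message
messages = [{"role": "user", "content": "What's the current time?"}]

# 2. Assistant message with the tool use block.
# Stand-in for response.content; the ID and empty input are hypothetical.
assistant_content = [{
    "type": "tool_use",
    "id": "example_id",
    "name": "get_current_datetime",
    "input": {},
}]
messages.append({"role": "assistant", "content": assistant_content})

# 3. User message with the tool result block, reusing the same ID
messages.append({
    "role": "user",
    "content": [{
        "type": "tool_result",
        "tool_use_id": assistant_content[0]["id"],
        "content": "15:04:22",
        "is_error": False,
    }],
})

roles = [m["role"] for m in messages]  # ["user", "assistant", "user"]
```

If the assistant message were left out, the tool_use_id would point at a tool call that does not appear anywhere in the history.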

Making the Final Request

When sending the follow-up request, you must still include the tool schema, even if you don't expect Claude to make another tool call. Claude needs the schema to understand the tool use and tool result blocks in your conversation history.

python
client.messages.create(
    model=model,
    max_tokens=1000,
    messages=messages,                    # full history, including the tool result
    tools=[get_current_datetime_schema]   # schema is still required
)

[Figure: Our server sends Claude the tool schema, the question "What's the current time?", and the tool use and tool result blocks.]

Claude then responds with a final message that works the tool result into a natural answer for the user. The tool use workflow is now complete: Claude can access real-time information through your custom function.
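
Reading that final message might look like the sketch below. The final_text helper, the stand-in response object, and its wording are hypothetical; the check relies on the response's stop_reason field, which is "tool_use" when Claude asks for a tool call.

```python
from types import SimpleNamespace


def final_text(response):
    """Hypothetical helper: return Claude's answer, or None if it wants another tool call."""
    if response.stop_reason == "tool_use":
        return None
    # Select blocks by type here as well, then join their text
    return "".join(b.text for b in response.content if b.type == "text")


# Stand-in for the object returned by client.messages.create
final_response = SimpleNamespace(
    stop_reason="end_turn",
    content=[SimpleNamespace(type="text", text="The current time is 15:04:22.")],
)

answer = final_text(final_response)  # "The current time is 15:04:22."
```

A None result means Claude requested another tool call, so you would run it and send back a new tool result in the same way.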