When you ask Claude for structured output like JSON, Python code, or bulleted lists, you'll often run into the same problem: Claude tries to be helpful and adds explanatory text around the content. That's useful in a conversation, but sometimes you need the raw data and nothing else.

Consider a web app that generates AWS EventBridge rules. Users enter a description, click Generate, and expect clean JSON they can immediately copy and use. If Claude wraps the JSON in a markdown code block and adds explanatory text, users can't copy the entire response; they have to select the JSON portion by hand.

[Figure: EventBridge Rule Generator app with the input "Rule to monitor EC2 instances", a Generate button, and clean JSON with a copy button.]

The Problem with Default Responses

By default, when you ask Claude to generate JSON, you might get something like this:

markdown
```json
{
  "source": ["aws.ec2"],
  "detail-type": ["EC2 Instance State-change Notification"],
  "detail": {
    "state": ["running"]
  }
}
```

This rule captures EC2 instance state changes when instances start running.

The JSON is correct, but it's wrapped in markdown formatting and includes explanatory text. For a web app where users need to copy the raw JSON, this creates friction in the user experience.
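
The same wrapping also breaks code that consumes the response. Here's a minimal sketch, using a hard-coded, shortened copy of the response above instead of a live API call. The is_valid_json helper is hypothetical and exists only for this example.

```python
import json

FENCE = "`" * 3  # three backticks, the markdown code fence marker

# Assumption: a shortened, hard-coded stand-in for a default response.
default_response = (
    f"{FENCE}json\n"
    '{"source": ["aws.ec2"], "detail": {"state": ["running"]}}\n'
    f"{FENCE}\n\n"
    "This rule captures EC2 instance state changes when instances start running."
)


def is_valid_json(text):
    """Hypothetical helper: return True if the whole string parses as JSON."""
    try:
        json.loads(text)
    except json.JSONDecodeError:
        return False
    return True


# The second line of the sample is the JSON without fences or commentary.
raw_json = default_response.splitlines()[1]

print(is_valid_json(default_response))  # False
print(is_valid_json(raw_json))          # True
```

The rule itself is valid. The fence and the trailing sentence are what make the full response unparseable.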

The Solution: Assistant Message Prefilling + Stop Sequences

You can combine assistant message prefilling with stop sequences to get exactly the content you want. A stop sequence is a string that ends the response as soon as Claude generates it, so first let the chat function take a list of them:

python
def chat(messages, system=None, temperature=1.0, stop_sequences=[]):
    params = {
        "model": model,
        "max_tokens": 1000,
        "messages": messages,
        "temperature": temperature
    }
    if system:
        params["system"] = system
    if stop_sequences:
        params["stop_sequences"] = stop_sequences

    message = client.messages.create(**params)
    return message.content[0].text

Here's how the two work together:

python
messages = []

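add_user_message(messages, "Generate a very short event bridge rule as json")
# Prefill: start Claude's reply with an open JSON code block
add_assistant_message(messages, "```json")

# Stop as soon as Claude tries to close that block
text = chat(messages, stop_sequences=["```"])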
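
The snippet above relies on two helpers that aren't defined here. A minimal sketch, assuming each one simply appends a role/content dictionary to the list (your own versions may differ), also shows the conversation that gets sent:

```python
FENCE = "`" * 3  # three backticks, the markdown code fence marker


def add_user_message(messages, text):
    # Assumption: the helper just appends a user turn.
    messages.append({"role": "user", "content": text})


def add_assistant_message(messages, text):
    # Assumption: the helper just appends an assistant turn.
    messages.append({"role": "assistant", "content": text})


messages = []
add_user_message(messages, "Generate a very short event bridge rule as json")
add_assistant_message(messages, f"{FENCE}json")

print([m["role"] for m in messages])  # ['user', 'assistant']
```

Order matters: the assistant message acts as a prefill because it is the last entry in the list.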

The technique works in four steps:

  1. The user message tells Claude what to generate
  2. The prefilled assistant message puts Claude inside a markdown code block, as if it had opened the block itself
  3. Claude continues from there, writing just the JSON content
  4. When Claude tries to close the code block with ```, the stop sequence ends generation, and the closing ``` is left out of the returned text
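
Steps 3 and 4 happen on the API side, but the behavior is easy to imitate locally. This is a rough simulation, not how the API is implemented: the generate_until_stop function and the hard-coded chunks are hypothetical stand-ins for the model's output after the prefill.

```python
FENCE = "`" * 3  # three backticks, used as the stop sequence


def generate_until_stop(chunks, stop_sequences):
    """Hypothetical simulation: accumulate output until a stop sequence appears."""
    text = ""
    for chunk in chunks:
        text += chunk
        # Search the accumulated text so a match split across chunks is still found.
        hits = [text.find(s) for s in stop_sequences if s in text]
        if hits:
            return text[:min(hits)]  # drop the stop sequence and anything after it
    return text


# Assumption: what the model might write after the prefilled opening fence.
chunks = [
    "\n{",
    '"source": ',
    '["aws.ec2"]',
    "}\n",
    FENCE,
    "\n\nThis rule matches EC2 events.",
]

text = generate_until_stop(chunks, [FENCE])
print(repr(text))  # '\n{"source": ["aws.ec2"]}\n'
```

The simulation also shows a limit of the approach: generation stops at the first match, so choose a stop sequence that won't appear inside the content you want.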

[Figure: A stop sequence and a prefilled assistant message that opens a JSON block make Claude write only the JSON, not a description.]

The result is clean JSON with no extra formatting:

json
{
  "source": ["aws.ec2"],
  "detail-type": ["EC2 Instance State-change Notification"],
  "detail": {
    "state": ["running"]
  }
}

Processing the Response

The response often starts and ends with a newline, because Claude breaks the line after the opening fence and before the closing one. Strip the whitespace, then parse the JSON:

python
import json

# Remove surrounding newlines and parse the JSON into a Python dict
clean_json = json.loads(text.strip())
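
Parsing can still fail if the response hits the max_tokens limit before Claude reaches the closing fence. One way to guard against that, sketched below, is to check the stop_reason field on the API response. The chat function above returns only the text, so this assumes you pass message.stop_reason along yourself; parse_rule and the sample text are hypothetical.

```python
import json


def parse_rule(text, stop_reason):
    """Hypothetical helper: parse the response, rejecting truncated output."""
    if stop_reason == "max_tokens":
        raise ValueError("Response was cut off before the JSON was complete")
    return json.loads(text.strip())


# Assumption: sample text standing in for a real response.
sample_text = '\n{"source": ["aws.ec2"], "detail": {"state": ["running"]}}\n'

rule = parse_rule(sample_text, stop_reason="stop_sequence")

# Re-serialize with consistent indentation for the app's copy button.
display_text = json.dumps(rule, indent=2)
print(display_text)
```

Re-serializing the parsed value means users see consistently formatted JSON, however Claude laid it out.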

Beyond JSON

This technique isn't limited to JSON generation. Use it anytime you need structured data without commentary:

  • Python code snippets
  • Bulleted lists
  • CSV data
  • Any formatted content where you want just the content, not explanations

The key is identifying what Claude naturally wants to wrap your content in, then using that as your prefill and stop sequence. For code, it's usually markdown code blocks. For lists, it might be different formatting markers.
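
One way to generalize this is a small lookup table of prefill and stop pairs. This is a sketch under stated assumptions: the FORMATS table, the build_request helper, the list tags, and the sample CSV are all hypothetical, so test which markers work best for your prompts.

```python
import csv
import io

FENCE = "`" * 3  # three backticks, the markdown code fence marker

# Hypothetical table: format name -> (prefill, stop sequence)
FORMATS = {
    "json": (f"{FENCE}json", FENCE),
    "python": (f"{FENCE}python", FENCE),
    "csv": (f"{FENCE}csv", FENCE),
    "list": ("<list>", "</list>"),  # assumption: custom tags as delimiters
}


def build_request(prompt, fmt):
    """Hypothetical helper: return messages and stop sequences for a format."""
    prefill, stop = FORMATS[fmt]
    return {
        "messages": [
            {"role": "user", "content": prompt},
            {"role": "assistant", "content": prefill},
        ],
        "stop_sequences": [stop],
    }


request = build_request("List two EC2 instances and their states as CSV", "csv")

# Assumption: sample text standing in for a real CSV response.
sample_text = "\nname,state\nweb-1,running\nweb-2,stopped\n"
rows = list(csv.DictReader(io.StringIO(sample_text.strip())))
print(rows[0]["name"], rows[0]["state"])  # web-1 running
```

The returned keys match the chat function's parameter names, so you could call chat(**request). For the list format, it likely helps to mention the tags in the prompt so Claude knows to close them.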

Together, prefilling and stop sequences let you control where Claude's output starts and ends, which makes it much easier to use generated content in applications that need clean, structured data.