System prompts let you customize how Claude responds to user input. Instead of settling for generic answers, you can shape Claude's tone, style, and approach to match your specific use case.

[Figure: Math Tutor Specialist requirements beside a chat window awaiting the AI's reply]

Why System Prompts Matter

Consider building a math tutor chatbot. When a student asks "How do I solve 5x + 2 = 3 for x?", you want Claude to act like a real tutor, not just spit out the answer. A good math tutor should:

  • Initially give hints rather than complete solutions
  • Patiently walk students through problems step by step
  • Show solutions for similar problems as examples

You definitely don't want Claude to:

  • Immediately give direct answers
  • Tell students to just use a calculator
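
One way to turn these two lists into instructions for Claude is to write them out as prompt text. Here is a minimal sketch; the build_system_prompt helper and the exact prompt wording are hypothetical, and you could just as well write the string by hand.

```python
# Hypothetical helper: its name and the prompt layout are assumptions.
def build_system_prompt(role, should, should_not):
    """Combine a role with do/don't rules into one plain string."""
    lines = [f"You are {role}.", "", "You should:"]
    lines += [f"- {rule}" for rule in should]
    lines += ["", "You should not:"]
    lines += [f"- {rule}" for rule in should_not]
    return "\n".join(lines)


tutor_prompt = build_system_prompt(
    role="a patient math tutor",
    should=[
        "Initially give hints rather than complete solutions",
        "Patiently walk students through problems step by step",
        "Show solutions for similar problems as examples",
    ],
    should_not=[
        "Immediately give direct answers",
        "Tell students to just use a calculator",
    ],
)
print(tutor_prompt)
```

Keeping the rules in lists makes it easy to add or reword one requirement without touching the rest.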

How System Prompts Work

[Figure: Three benefits of system prompts, which customize Claude's tone and style of response, alongside the math tutor code]

You define a system prompt as a plain string and pass it to client.messages.create through the system parameter. The key benefits are:

  • It gives Claude guidance on how to respond
  • It leads Claude to respond the way someone in the specified role would
  • It helps keep Claude on task

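Here's the basic structure, assuming your API key is in the ANTHROPIC_API_KEY environment variable (the model ID is a placeholder to replace):

python
from anthropic import Anthropic

client = Anthropic()  # Assumes ANTHROPIC_API_KEY is set in the environment
model = "your-model-id"  # Placeholder: replace with a Claude model ID
messages = [{"role": "user", "content": "How do I solve 5x + 2 = 3 for x?"}]

system_prompt = """
You are a patient math tutor.
Do not directly answer a student's questions.
Guide them to a solution step by step.
"""

# The system prompt is a top-level argument, separate from the messages list
response = client.messages.create(
    model=model,
    messages=messages,
    max_tokens=1000,
    system=system_prompt,
)
print(response.content[0].text)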

Seeing the Difference

Without a system prompt, Claude typically gives a complete step-by-step solution right away. That answers the question, but it doesn't encourage the student to think through the problem themselves.
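
For the student's question, 5x + 2 = 3, that complete solution would cover roughly the steps worked out here. This is the underlying algebra, not a transcript of Claude's reply, whose wording will vary.

$$
\begin{aligned}
5x + 2 &= 3 \\
5x &= 1 && \text{(subtract 2 from both sides)} \\
x &= \tfrac{1}{5} && \text{(divide both sides by 5)}
\end{aligned}
$$

Substituting back confirms the result: 5 × 1/5 + 2 = 3.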

With the math tutor system prompt, Claude holds back the full solution and asks guiding questions instead, such as: "What do you think would be a good first step to isolate x? Consider what operation we might need to perform on both sides to start moving terms around."
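
To see the difference yourself, you can send the same question twice and change only the system prompt. This is a minimal sketch: compare_responses is a hypothetical helper, and it assumes client is an anthropic.Anthropic instance and that the first content block of each reply is text.

```python
# Hypothetical helper: the name and signature are assumptions.
def compare_responses(client, model, question, system_prompt):
    """Ask the same question without and with a system prompt."""
    messages = [{"role": "user", "content": question}]

    # First request: no system prompt at all
    plain = client.messages.create(
        model=model,
        max_tokens=1000,
        messages=messages,
    )

    # Second request: identical except for the system prompt
    guided = client.messages.create(
        model=model,
        max_tokens=1000,
        messages=messages,
        system=system_prompt,
    )

    # Assumes the first content block of each reply is text
    return plain.content[0].text, guided.content[0].text
```

Call it as compare_responses(client, model, "How do I solve 5x + 2 = 3 for x?", system_prompt) and print both results. Replies can vary from run to run, so compare their overall approach rather than their exact wording.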

Building a Flexible Chat Function

Rather than hard-coding a system prompt, you can make your chat function more reusable by accepting the prompt as an optional parameter:

python
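# Assumes client (an anthropic.Anthropic instance) and model are already defined
def chat(messages, system=None):
    params = {
        "model": model,
        "max_tokens": 1000,
        "messages": messages,
    }

    # Only send the system parameter when a prompt was provided
    if system:
        params["system"] = system

    message = client.messages.create(**params)
    # Return the text of the first content block in the reply
    return message.content[0].text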

This approach handles an important detail: Claude's API doesn't accept system=None, so the function adds the system parameter only when a prompt is provided and leaves it out of the request otherwise.
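
You can check this behavior without calling the API by pulling the parameter-building step out on its own. In this sketch, build_params is a hypothetical helper and "example-model" is a placeholder, not a real model ID.

```python
# Hypothetical helper that mirrors the parameter logic inside chat()
def build_params(model, messages, system=None):
    params = {"model": model, "max_tokens": 1000, "messages": messages}
    # None and "" are both falsy, so neither one is added to the request
    if system:
        params["system"] = system
    return params


question = [{"role": "user", "content": "How do I solve 5x + 2 = 3 for x?"}]
model_id = "example-model"  # Placeholder, not a real model ID

print("system" in build_params(model_id, question))                        # False
print("system" in build_params(model_id, question, system=""))             # False
print("system" in build_params(model_id, question, system="Be a tutor."))  # True
```

Because the check tests truthiness, an empty string is treated the same as passing no system prompt.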

Now you can call your chat function with or without a system prompt:

python
messages = [{"role": "user", "content": "How do I solve 5x + 2 = 3 for x?"}]

# Without system prompt
answer = chat(messages)

# With system prompt
system = """
You are a patient math tutor.
Do not directly answer a student's questions.
Guide them to a solution step by step.
"""
answer = chat(messages, system=system)
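
The Messages API doesn't remember earlier requests, so a tutoring session that runs over several turns needs to send the system prompt with every call. Here is one possible sketch; tutor_turn is a hypothetical helper, and it assumes client is an anthropic.Anthropic instance and that the first content block of each reply is text.

```python
# Hypothetical helper: the name and signature are assumptions.
def tutor_turn(client, model, messages, user_text, system):
    """Add the student's message, get a reply, and record it in the history."""
    messages.append({"role": "user", "content": user_text})

    # The system prompt goes out with every request, outside the history
    response = client.messages.create(
        model=model,
        max_tokens=1000,
        messages=messages,
        system=system,
    )

    # Assumes the first content block of the reply is text
    reply = response.content[0].text
    messages.append({"role": "assistant", "content": reply})
    return reply
```

Start with an empty history list and pass the same list and the same system string to tutor_turn for each new student message. The history grows with each turn while the tutor role stays fixed.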

System prompts are essential for building AI applications that behave consistently and fit their intended purpose. They turn generic responses into specialized, role-appropriate ones.