Temperature is a parameter that controls how predictable or creative Claude's responses will be. Knowing how to set it lets you match Claude's output to what your application needs, whether that is consistency or variety.

How Claude Generates Text

Before diving into temperature, it helps to understand how Claude generates text. When you send Claude a prompt like "What do you think?", it goes through three key steps:

  • Tokenization - Breaking your input into smaller chunks called tokens
  • Prediction - Calculating a probability for each possible next token
  • Sampling - Choosing one token based on those probabilities

Figure: Diagram of next-token probabilities: "about" 0.3, "would" 0.2, "of", "is" and "when" 0.1 each, "makes" and "we" 0.05 each.

In this example, Claude might assign a 30% probability to "about", 20% to "would", 10% to "of", and so on. The model then selects one token, appends it to the text so far, and repeats the prediction and sampling steps to build complete sentences.

Figure: The token list as a bar chart: "about" 30%, "would" 20%, "of", "is" and "when" 10% each, "makes" and "we" 5% each.
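
The three steps can be sketched as a toy loop. This is a minimal illustration, not how Claude is built: the helpers tokenize, predict, sample, and generate are hypothetical, whitespace splitting stands in for the real tokenizer, and a fixed table of the probabilities above stands in for the model.

```python
import random

# Probabilities from the diagram. They sum to 0.9, so they are used as relative weights.
NEXT_TOKEN_PROBS = {
    "about": 0.3, "would": 0.2, "of": 0.1, "is": 0.1,
    "when": 0.1, "makes": 0.05, "we": 0.05,
}


def tokenize(text):
    # Assumption: splitting on whitespace stands in for the real tokenizer.
    return text.split()


def predict(tokens):
    # Assumption: a fixed table. A real model computes this from the tokens so far.
    return NEXT_TOKEN_PROBS


def sample(probs, rng):
    # Pick one token at random, weighted by its probability.
    return rng.choices(list(probs), weights=list(probs.values()), k=1)[0]


def generate(prompt, num_tokens, seed=0):
    # Hypothetical helper: tokenize once, then predict and sample in a loop.
    rng = random.Random(seed)
    tokens = tokenize(prompt)
    for _ in range(num_tokens):
        tokens.append(sample(predict(tokens), rng))
    return tokens


print(" ".join(generate("What do you think?", num_tokens=3)))
```

Because the table never changes, the output will not read as a real sentence. The point is the shape of the loop: each sampled token becomes part of the input for the next prediction.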

What Temperature Does

Temperature is a decimal value between 0 and 1 that reshapes these probabilities before a token is sampled. Think of it as a "creativity dial" on Claude's responses.
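
One common way to define temperature is softmax scaling (this lesson does not give the exact formula). The symbols are introduced for illustration: $z_i$ is the raw score a model gives token $i$, $T > 0$ is the temperature, and $p_i(T)$ is the resulting probability.

$$
p_i(T) = \frac{\exp(z_i / T)}{\sum_j \exp(z_j / T)},
\qquad
\frac{p_i(T)}{p_k(T)} = \left( \frac{p_i(1)}{p_k(1)} \right)^{1/T}
$$

With this formula, if "about" is $0.3 / 0.2 = 1.5$ times as likely as "would" at $T = 1$, it becomes $1.5^2 = 2.25$ times as likely at $T = 0.5$ and $1.5^{10} \approx 57.7$ times as likely at $T = 0.1$. Lowering the temperature widens the lead of whichever token was already ahead.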

Figure: At low temperature, "about" is at 100% and the rest are at 0%; at high temperature, the seven tokens get 23%, 18%, 15%, 12%, 12%, 11% and 9%.

At low temperatures (near 0), Claude becomes nearly deterministic: it almost always picks the highest-probability token. At high temperatures (near 1), probability is spread more evenly across the options, so less likely tokens get picked more often and the output becomes more varied and creative.
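
Here is a minimal sketch of that effect, assuming standard softmax temperature scaling rather than Claude's confirmed internals. The apply_temperature helper is hypothetical, and the input is the example probability table from earlier in this lesson.

```python
import math

PROBS = {
    "about": 0.3, "would": 0.2, "of": 0.1, "is": 0.1,
    "when": 0.1, "makes": 0.05, "we": 0.05,
}


def apply_temperature(probs, temperature):
    # Hypothetical helper. Assumption: standard softmax scaling.
    if temperature == 0:
        # Dividing by zero is undefined, so give everything to the top token.
        top = max(probs, key=probs.get)
        return {token: float(token == top) for token in probs}

    # Convert to log scores and divide by the temperature.
    scores = {token: math.log(p) / temperature for token, p in probs.items()}
    # Subtract the largest score so the top weight is 1 and the total is never zero.
    peak = max(scores.values())
    weights = {token: math.exp(s - peak) for token, s in scores.items()}
    total = sum(weights.values())
    return {token: w / total for token, w in weights.items()}


for t in (0.0, 0.5, 1.0):
    share = apply_temperature(PROBS, t)["about"]
    print(t, f"{share:.0%}")
# 0.0 100%
# 0.5 55%
# 1.0 33%
```

In this sketch, a temperature of 1.0 keeps the original proportions (rescaled to sum to 1), so the numbers differ from the illustrative ones in the figure. The trend is the same: the share held by "about" shrinks as temperature rises.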

Interactive Temperature Demo

Claude's interactive demo shows temperature in action: the probability distribution changes as you move the temperature slider.

Figure: Temperature demo with the slider at 0.49: "about" is near 60%, while "would", "of", "is", "when", "makes" and "we" are each under 10%.

At temperature 0.0, "about" gets 100% probability - completely deterministic. At temperature 1.0, probabilities spread more evenly across all possible tokens, introducing randomness and creativity.
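
You can approximate the slider in a terminal. This sketch assumes standard softmax scaling (written as raising each probability to the power 1/temperature), so its values will not match the demo exactly. It also uses Shannon entropy, which is not part of the demo, as one way to put a number on "spread more evenly". The scale and entropy_bits helpers are hypothetical.

```python
import math

# "about", "would", "of", "is", "when", "makes", "we"
PROBS = [0.3, 0.2, 0.1, 0.1, 0.1, 0.05, 0.05]


def scale(probs, temperature):
    # Hypothetical helper. Assumption: standard softmax scaling.
    if temperature == 0:
        top = probs.index(max(probs))
        return [float(i == top) for i in range(len(probs))]
    weights = [p ** (1 / temperature) for p in probs]
    total = sum(weights)
    return [w / total for w in weights]


def entropy_bits(probs):
    # Hypothetical helper: 0 bits means one certain token; more bits means more spread.
    return sum(p * math.log2(1 / p) for p in probs if p > 0)


for t in (0.0, 0.25, 0.49, 0.75, 1.0):
    scaled = scale(PROBS, t)
    bar = "#" * round(scaled[0] * 20)  # Bar length tracks the share held by "about"
    print(f"T={t:.2f}  entropy={entropy_bits(scaled):.2f} bits  {bar}")
```

As the temperature rises, the bar for "about" gets shorter and the entropy grows toward its ceiling of log2(7), about 2.81 bits, which would be a perfectly even split across seven tokens.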

Choosing the Right Temperature

Different tasks call for different temperature ranges:

Figure: Low, medium and high temperature ranges and their uses (listed below), with an arrow from "Less creative" to "More creative".

Low Temperature (0.0 - 0.3)

  • Factual responses
  • Coding assistance
  • Data extraction
  • Content moderation

Medium Temperature (0.4 - 0.7)

  • Summarization
  • Educational content
  • Problem-solving
  • Creative writing with constraints

High Temperature (0.8 - 1.0)

  • Brainstorming
  • Creative writing
  • Marketing content
  • Joke generation
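
If your application handles several kinds of tasks, you might keep these ranges in one place. This is a minimal sketch: the ranges come from the lists above, while the task keys, the starting_temperature helper, and the choice of each range's midpoint are assumptions made for illustration.

```python
# Ranges from the lists above, as (low end, high end).
RANGES = {"low": (0.0, 0.3), "medium": (0.4, 0.7), "high": (0.8, 1.0)}

# Hypothetical task keys, covering two tasks from each list.
TASK_RANGE = {
    "coding": "low",
    "data_extraction": "low",
    "summarization": "medium",
    "problem_solving": "medium",
    "brainstorming": "high",
    "marketing": "high",
}


def starting_temperature(task):
    # Hypothetical helper. Assumption: the midpoint is a reasonable first guess.
    low, high = RANGES[TASK_RANGE[task]]
    return round((low + high) / 2, 2)


print(starting_temperature("coding"))         # 0.15
print(starting_temperature("summarization"))  # 0.55
print(starting_temperature("brainstorming"))  # 0.9
```

Treat these values as starting points and adjust them after looking at real responses.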

Implementing Temperature in Code

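Adding temperature support to your chat function takes two small changes. Here's how to modify your existing function. The setup lines at the top are an assumption: keep your own client and model definitions if you already have them, and note that CLAUDE_MODEL is a hypothetical environment variable name.

python
import os

from anthropic import Anthropic

client = Anthropic()  # Reads ANTHROPIC_API_KEY from the environment
model = os.environ["CLAUDE_MODEL"]  # Assumption: hypothetical variable holding your model ID

def chat(messages, system=None, temperature=1.0):
    params = {
        "model": model,
        "max_tokens": 1000,
        "messages": messages,
        "temperature": temperature,
    }

    # Only send a system prompt when one is provided
    if system:
        params["system"] = system

    message = client.messages.create(**params)
    # Return the text of the first content block
    return message.content[0].text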

The two changes are adding a temperature parameter with a default of 1.0 and including "temperature": temperature in the params dictionary.
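
To confirm the value actually reaches the request, you can run the function against a mock client, with no API key needed. This is a minimal sketch: the mock, the "stub reply" text, and the "placeholder-model" name are stand-ins assumed for illustration.

```python
from types import SimpleNamespace
from unittest.mock import MagicMock

# Assumption: a mock stands in for the real client and returns a canned reply.
client = MagicMock()
client.messages.create.return_value = SimpleNamespace(
    content=[SimpleNamespace(text="stub reply")]
)
model = "placeholder-model"  # Hypothetical name, not a real model ID


def chat(messages, system=None, temperature=1.0):
    params = {
        "model": model,
        "max_tokens": 1000,
        "messages": messages,
        "temperature": temperature,
    }
    if system:
        params["system"] = system
    message = client.messages.create(**params)
    return message.content[0].text


messages = [{"role": "user", "content": "What do you think?"}]

# call_args records the arguments of the most recent call to the mock.
chat(messages)
print(client.messages.create.call_args.kwargs["temperature"])  # 1.0

chat(messages, temperature=0.2)
print(client.messages.create.call_args.kwargs["temperature"])  # 0.2
```

Because temperature has a default value, existing calls to chat keep working without changes.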

Testing Temperature Effects

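To see temperature in action, try generating movie ideas with different settings. The prompt wording here is an assumed example:

python
# Assumption: example prompt, replace it with your own
messages = [{"role": "user", "content": "Generate a one-sentence movie idea."}]

# Low temperature - more predictable
print(chat(messages, temperature=0.0))

# High temperature - more creative
print(chat(messages, temperature=1.0))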

Run each call several times. At temperature 0.0, you might consistently get responses like "A time-traveling archaeologist must prevent ancient artifacts from being stolen." At temperature 1.0, you'll typically see much more variety in themes, characters, and plot elements.
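
One simple way to compare settings is to repeat the same prompt and count the distinct responses. In this sketch, count_distinct and fake_chat are hypothetical helpers, and the three ideas and their weights are made-up placeholders so the code runs offline. They are not real Claude output.

```python
import random

rng = random.Random(0)

# Assumption: placeholder responses with made-up weights.
IDEAS = {"idea A": 0.5, "idea B": 0.3, "idea C": 0.2}


def fake_chat(messages, temperature=1.0):
    # Hypothetical stand-in for chat(); it ignores the messages.
    if temperature == 0:
        return max(IDEAS, key=IDEAS.get)
    weights = [p ** (1 / temperature) for p in IDEAS.values()]
    return rng.choices(list(IDEAS), weights=weights, k=1)[0]


def count_distinct(chat_fn, messages, temperature, runs=20):
    # Hypothetical helper: send the same prompt repeatedly and count unique replies.
    replies = {chat_fn(messages, temperature=temperature) for _ in range(runs)}
    return len(replies)


messages = [{"role": "user", "content": "Generate a one-sentence movie idea."}]
for t in (0.0, 1.0):
    print(t, count_distinct(fake_chat, messages, t))
```

To try it against the API, pass your chat function in place of fake_chat and lower runs, since each run is a separate request. Exact string matching counts two rewordings of the same idea as distinct, so it helps to read the responses as well.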

Key Takeaways

Remember that a higher temperature doesn't guarantee different outputs; it only makes them more likely. Even at high temperatures, Claude might occasionally produce similar responses. The key is matching the temperature to your use case:

  • Need consistent, factual responses? Use low temperature
  • Want creative brainstorming? Dial up the temperature
  • Somewhere in between? Medium temperatures work well for most general tasks
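
A quick calculation shows why repeats still happen at high temperature. This sketch uses the low- and high-temperature percentages from the earlier figure and assumes two independent draws of a single token. The match_probability helper is hypothetical.

```python
# Percentages from the figure, one entry per token.
LOW = [1.0, 0.0, 0.0, 0.0, 0.0, 0.0, 0.0]
HIGH = [0.23, 0.18, 0.15, 0.12, 0.12, 0.11, 0.09]


def match_probability(probs):
    # Hypothetical helper. Assumption: two independent draws of one token.
    # Both draws land on a given token with probability p * p; sum over all tokens.
    return sum(p * p for p in probs)


print(f"{match_probability(LOW):.1%}")   # 100.0%
print(f"{match_probability(HIGH):.1%}")  # 15.7%
```

Even with the flatter distribution, two runs would pick the same next token roughly one time in six.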

Temperature is one of the most practical parameters you can adjust to shape Claude's behavior for a given task.