Text chunking is one of the most critical steps in building a RAG (Retrieval-Augmented Generation) pipeline. Chunks are the units that get retrieved, so how you break up your documents directly affects the quality of the entire system. A poor chunking strategy can insert irrelevant context into your prompts, causing your AI to give completely wrong answers.

[Figure: A source document, an annual financial report, split into six chunks labeled Chunk 1 through Chunk 6.]

Consider this example: you have a document with sections on medical research and software engineering. If you chunk poorly, a user asking "How many bugs did engineers fix this year?" might get a medical research chunk instead of a software engineering one, simply because the medical section uses the word "bug" in a different sense.

[Figure: The user's question and a chunk are inserted into the prompt, where the chunk calls XDR-47 a "bug" we have not seen before.]

This is why choosing the right chunking strategy matters so much. Let's explore three main approaches, plus a practical sentence-based middle ground.

[Figure: Size-based, structure-based, and semantic-based chunking compared side by side with their trade-offs.]

Size-Based Chunking

Size-based chunking is the simplest approach: you divide your text into strings of (nearly) equal length. If you have a 325-character document, you might split it into three chunks of roughly 108 characters each.

[Figure: Size-based chunking cuts words: chunk 1 ends "signific", chunk 2 starts "ant" and ends "Engineeri".]
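
Since 325 does not divide evenly by three, one chunk has to absorb the leftover character. Here's a minimal sketch of that arithmetic; the function name split_evenly, its num_chunks parameter, and the placeholder text are hypothetical, and giving the remainder to the earliest chunks is just one possible choice:

```python
def split_evenly(text, num_chunks):
    """Hypothetical helper: split text into num_chunks nearly equal strings."""
    if num_chunks < 1:
        raise ValueError("num_chunks must be at least 1")

    base, extra = divmod(len(text), num_chunks)
    chunks = []
    start = 0
    for i in range(num_chunks):
        # Assumption: the first `extra` chunks each take one leftover character.
        size = base + (1 if i < extra else 0)
        chunks.append(text[start:start + size])
        start += size
    return chunks


# Placeholder text standing in for a 325-character document.
sample = "x" * 325
print([len(chunk) for chunk in split_evenly(sample, 3)])  # [109, 108, 108]
```

The cut points depend only on character counts, so they can land in the middle of a word.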

This method is easy to implement and works with any type of document, but it has clear downsides:

  • Words and sentences get cut off partway through
  • Chunks lose important context from surrounding text
  • Section headers might be separated from their content

[Figure: Three size-based chunks that split mid-word: "signific" then "ant", and "Software Engineeri" then "ng".]

To address these issues, you can add overlap between chunks. This means each chunk includes some characters from the neighboring chunks, providing better context and ensuring complete words and sentences.

[Figure: The outlined chunk in the source document becomes an output chunk that spans both section headers and ends mid-sentence.]

Here's a basic implementation:

python
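def chunk_by_char(text, chunk_size=150, chunk_overlap=20):
    # An overlap as large as the chunk would never advance, so reject it.
    if not 0 <= chunk_overlap < chunk_size:
        raise ValueError("chunk_overlap must be >= 0 and < chunk_size")

    chunks = []
    start_idx = 0

    while start_idx < len(text):
        end_idx = min(start_idx + chunk_size, len(text))
        chunk_text = text[start_idx:end_idx]
        chunks.append(chunk_text)

        # Step back by chunk_overlap so the next chunk repeats the tail of
        # this one; stop once the end of the text has been reached.
        start_idx = (
            end_idx - chunk_overlap if end_idx < len(text) else len(text)
        )

    return chunks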
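
Character offsets can still slice through words. If whole words matter to you, one option is to pack words up to the size limit and measure the overlap in words instead. This is a sketch of that variant, not part of the basic approach; the name chunk_by_whole_words and the overlap_words parameter are hypothetical, and it assumes words are separated by whitespace:

```python
def chunk_by_whole_words(text, chunk_size=150, overlap_words=3):
    """Hypothetical variant: size-limited chunks that never split a word."""
    if overlap_words < 0:
        raise ValueError("overlap_words must be >= 0")

    # Assumption: whitespace separates words (original spacing is not kept).
    words = text.split()
    chunks = []
    start = 0

    while start < len(words):
        # Always take one word, then add more while they fit in chunk_size.
        end = start + 1
        length = len(words[start])
        while end < len(words) and length + 1 + len(words[end]) <= chunk_size:
            length += 1 + len(words[end])
            end += 1
        chunks.append(" ".join(words[start:end]))

        if end == len(words):
            break

        # Back up for the overlap, but always move forward at least one word.
        start = max(end - overlap_words, start + 1)
        # Shrink the overlap until the next unseen word fits in the chunk.
        while start < end and len(" ".join(words[start:end + 1])) > chunk_size:
            start += 1

    return chunks


print(chunk_by_whole_words("one two three four five six", 13, 1))
# ['one two three', 'three four', 'four five six']
```

A single word longer than chunk_size becomes its own oversized chunk rather than being cut.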

Structure-Based Chunking

Structure-based chunking divides text along the document's natural structure: headers, paragraphs, and sections. This works well when your documents are consistently formatted, like Markdown files.

[Figure: Source document split into three chunks: the opening line, Section 1 Medical Research, and Section 2 Software Engineering.]

For a Markdown document, you can split on header markers:

python
import re

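def chunk_by_section(document_text):
    # Split wherever a level-2 header follows a newline. re.split removes
    # the "\n## " marker itself but keeps the header text in the chunk.
    pattern = r"\n## "
    return re.split(pattern, document_text)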

This approach gives you clean, meaningful chunks because each one represents a complete section. However, it only works when you can rely on your documents having that structure. Many real-world documents are plain text or PDFs without clear structural markers.
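
The sketch below shows both the strength and the limitation. It's a small variation that splits on any header level and keeps the markers by using a lookahead. The name chunk_by_heading and the sample text are hypothetical, and it assumes Python 3.7 or later (where re.split can split on zero-width matches) and headers written with leading # characters:

```python
import re


def chunk_by_heading(document_text):
    """Hypothetical variant: split before each Markdown header, keeping it."""
    # (?m)^ matches at every line start; the lookahead consumes nothing,
    # so the "#" markers stay attached to their section.
    # Assumption: any line starting with 1-6 "#" and a space is a header.
    parts = re.split(r"(?m)^(?=#{1,6} )", document_text)
    return [part.strip() for part in parts if part.strip()]


# Hypothetical sample text.
structured = (
    "Annual report\n"
    "## Section 1: Medical Research\nLab notes.\n"
    "## Section 2: Software Engineering\nRelease notes."
)
print(len(chunk_by_heading(structured)))  # 3

# Without headers, the whole document comes back as a single chunk.
print(len(chunk_by_heading("Plain text.\nNo headers here.")))  # 1
```

Keep in mind that this pattern would also match a "# comment" line inside a code block, so documents containing code may need a real Markdown parser.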

Semantic-Based Chunking

Semantic-based chunking is the most sophisticated approach. You divide text into sentences, use natural language processing to measure how related consecutive sentences are, and then build chunks from runs of related sentences, starting a new chunk where the topic shifts.

This method is computationally expensive but tends to produce the most relevant chunks. It has to model the meaning of individual sentences, which makes it more complex to implement than the other strategies.
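
Here's a minimal sketch of the grouping logic. To keep it dependency-free, it swaps in a bag-of-words cosine similarity, which only measures shared words and not meaning; a real system would more likely compare sentence embeddings. The function names, the 0.2 threshold, and the sample text are all assumptions:

```python
import math
import re
from collections import Counter


def bag_of_words_cosine(a, b):
    """Stand-in similarity: cosine of word counts (lexical, not semantic)."""
    counts_a = Counter(re.findall(r"[a-z0-9]+", a.lower()))
    counts_b = Counter(re.findall(r"[a-z0-9]+", b.lower()))
    dot = sum(count * counts_b[word] for word, count in counts_a.items())
    norm_a = math.sqrt(sum(c * c for c in counts_a.values()))
    norm_b = math.sqrt(sum(c * c for c in counts_b.values()))
    return dot / (norm_a * norm_b) if norm_a and norm_b else 0.0


def chunk_by_similarity(text, similarity=bag_of_words_cosine, threshold=0.2):
    """Hypothetical helper: group consecutive sentences that look related."""
    # Assumption: 0.2 is an illustrative threshold, not a tuned value.
    sentences = [s for s in re.split(r"(?<=[.!?])\s+", text.strip()) if s]
    if not sentences:
        return []

    groups = [[sentences[0]]]
    for previous, current in zip(sentences, sentences[1:]):
        if similarity(previous, current) >= threshold:
            groups[-1].append(current)  # related: extend the current chunk
        else:
            groups.append([current])  # topic shift: start a new chunk
    return [" ".join(group) for group in groups]


# Hypothetical sample text with one topic shift.
sample = (
    "Researchers studied a virus. Researchers sequenced that virus. "
    "Engineers fixed software defects. Engineers shipped software updates."
)
for chunk in chunk_by_similarity(sample):
    print(chunk)
# Researchers studied a virus. Researchers sequenced that virus.
# Engineers fixed software defects. Engineers shipped software updates.
```

Because the similarity function is a parameter, you could plug in an embedding-based one without touching the grouping loop, though you'd need to tune the threshold for it.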

Sentence-Based Chunking

A practical middle ground is chunking by sentences. You split the text into individual sentences using regular expressions, then group them into chunks with optional overlap:

python
def chunk_by_sentence(text, max_sentences_per_chunk=5, overlap_sentences=1):
    sentences = re.split(r"(?<=[.!?])\s+", text)
    
    chunks = []
    start_idx = 0
    
    while start_idx < len(sentences):
        end_idx = min(start_idx + max_sentences_per_chunk, len(sentences))
        current_chunk = sentences[start_idx:end_idx]
        chunks.append(" ".join(current_chunk))
        
        start_idx += max_sentences_per_chunk - overlap_sentences
        
        if start_idx < 0:
            start_idx = 0
    
    return chunks
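
The regular expression treats every period followed by whitespace as a sentence boundary, so abbreviations like "Dr." get split off on their own. One possible patch, sketched here, is to rejoin a piece with the next one when it ends in a known abbreviation. The name split_sentences, the ABBREVIATIONS list, and the sample text are hypothetical, and the list is deliberately incomplete:

```python
import re

# Assumption: a small illustrative list; extend it for your own documents.
ABBREVIATIONS = {"dr.", "mr.", "ms.", "e.g.", "i.e."}


def split_sentences(text):
    """Hypothetical helper: regex sentence split that skips abbreviations."""
    pieces = [p for p in re.split(r"(?<=[.!?])\s+", text.strip()) if p]
    sentences = []
    for piece in pieces:
        # If the previous piece ended in an abbreviation, continue it.
        if sentences and sentences[-1].split()[-1].lower() in ABBREVIATIONS:
            sentences[-1] += " " + piece
        else:
            sentences.append(piece)
    return sentences


print(split_sentences("Dr. Lee joined. Sales rose."))
# ['Dr. Lee joined.', 'Sales rose.']
```

You could call this in place of the re.split line in chunk_by_sentence and leave the grouping loop unchanged.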

Choosing Your Strategy

Your choice depends on your use case and on what you can guarantee about your documents' structure:

  • Structure-based: Best results when you control document formatting (like internal company reports)
  • Sentence-based: Good middle ground for most text documents
  • Size-based: Most reliable fallback that works with any content type, including code
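
If your pipeline ingests mixed content, these guidelines can be turned into a rough rule of thumb. This is only a sketch: the name choose_strategy, the trusted_format and is_code flags, and the detection checks are assumptions for illustration:

```python
import re


def choose_strategy(text, trusted_format=False, is_code=False):
    """Hypothetical helper: suggest a chunking strategy for one document."""
    # Code rarely has prose sentences, so use the size-based fallback.
    if is_code:
        return "size"
    # Assumption: "## " headers count only when you control the formatting.
    if trusted_format and re.search(r"(?m)^## ", text):
        return "structure"
    # Assumption: punctuation followed by whitespace suggests prose.
    if re.search(r"[.!?]\s+", text):
        return "sentence"
    return "size"


print(choose_strategy("Intro\n## Results\nDone.", trusted_format=True))  # structure
print(choose_strategy("First point. Second point."))  # sentence
print(choose_strategy("x = 1", is_code=True))  # size
```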

Size-based chunking with overlap is often the go-to choice in production because it's simple, reliable, and works with any document type. The results may not be perfect, but it consistently produces reasonable chunks of predictable size that won't break your pipeline.

Remember: there's no single "best" chunking strategy. The right approach depends on your specific documents, use cases, and the trade-offs you're willing to make between implementation complexity and chunk quality.