After breaking a document into chunks, the next step in a RAG pipeline is finding the chunks most relevant to a user's question. This is a search problem: you need to look through all your text chunks and pick out the ones that relate to what the user is asking.

[Figure: the user question "How many bugs did engineers fix this year?" and three text chunks, one calling XDR-47 a "bug".]
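
One way to picture this search is "score every chunk against the question, then keep the best few." Here's a minimal sketch of that shape. The function names, the chunk labels, and the scores are all made up for illustration; a real pipeline would plug in an actual relevance measure.

```python
from typing import Callable, List


def top_k_chunks(
    question: str,
    chunks: List[str],
    score: Callable[[str, str], float],
    k: int = 2,
) -> List[str]:
    """Hypothetical helper: return the k chunks with the highest score."""
    ranked = sorted(chunks, key=lambda chunk: score(question, chunk), reverse=True)
    return ranked[:k]


# Assumption: invented chunks and invented relevance scores
made_up_scores = {
    "chunk about medical research": 0.2,
    "chunk about software fixes": 0.9,
    "chunk about finances": 0.1,
}


def placeholder_score(question: str, chunk: str) -> float:
    # Ignores the question and looks up the invented score
    return made_up_scores[chunk]


question = "How many bugs did engineers fix this year?"
best = top_k_chunks(question, list(made_up_scores), placeholder_score)
print(best)  # ['chunk about software fixes', 'chunk about medical research']
```

The ranking step stays the same whatever scoring function you pass in, so the quality of the results depends on how relevance is scored.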

The most common approach for finding relevant chunks is semantic search. Keyword-based search looks for exact word matches, while semantic search uses text embeddings to compare the meaning and context of the user's question with those of each text chunk.
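
To see where word matching can go wrong, here's a rough sketch of a keyword scorer that counts shared words. The two chunk texts, the stop-word list, and the helper names are hypothetical, and the plural handling is deliberately crude.

```python
import re

# Assumption: a tiny, hand-picked stop-word list
STOP_WORDS = {"how", "many", "did", "this", "the", "a", "in"}


def keywords(text: str) -> set:
    """Lowercase, drop stop words, and strip a trailing 's' ("bugs" -> "bug")."""
    words = re.findall(r"[a-z]+", text.lower())
    return {w[:-1] if w.endswith("s") else w for w in words if w not in STOP_WORDS}


def keyword_score(question: str, chunk: str) -> int:
    """Count the keywords that the question and the chunk have in common."""
    return len(keywords(question) & keywords(chunk))


question = "How many bugs did engineers fix this year?"
# Assumption: invented chunk text
medical = "Researchers tracked a drug-resistant bug in hospitals this year."
software = "The software team patched several infection vectors in the network."

print(keyword_score(question, medical))   # 2 (shares "bug" and "year")
print(keyword_score(question, software))  # 0
```

The medical chunk wins on shared words even though the question is about software engineering. That is the kind of mismatch semantic search aims to avoid.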

[Figure: the question "How many bugs did engineers fix this year?" above a medical chunk that says "bug" and a software chunk on infection vectors.]

Text Embeddings

A text embedding is a numerical representation of the meaning contained in some text. Think of it as converting words and sentences into a format that computers can work with mathematically.

[Figure: "I'm very happy today!", "That movie wasn't great" and "abcd", each becoming a list of numbers such as 0.279, -0.05.]

Here's how the process works:

  • You feed text into an embedding model
  • The model outputs a long list of numbers (the embedding)
  • Each number ranges from -1 to +1
  • These numbers represent different qualities or features of the input text
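
The input and output shape of these steps can be sketched without a real model. The toy_embedding function below is a hypothetical stand-in that produces pseudo-random numbers, so it captures no meaning at all. It only illustrates a fixed-length output and why scaling a vector to length 1 keeps every number between -1 and +1. The size of 8 is an arbitrary choice.

```python
import hashlib
import math
import random


def toy_embedding(text: str, dims: int = 8) -> list:
    """Hypothetical stand-in for an embedding model (NOT semantic)."""
    # Seed from the text so the same input always gives the same output
    digest = hashlib.sha256(text.encode("utf-8")).digest()
    rng = random.Random(int.from_bytes(digest[:8], "big"))
    raw = [rng.gauss(0, 1) for _ in range(dims)]

    # Scale to length 1; no single component can then exceed 1 in magnitude
    length = math.sqrt(sum(x * x for x in raw))
    return [x / length for x in raw]


for text in ["I'm very happy today!", "That movie wasn't great", "abcd"]:
    vector = toy_embedding(text)
    # Prints "8 True" for each text, regardless of the text's length
    print(len(vector), all(-1 <= x <= 1 for x in vector))
```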

Understanding the Numbers

Each number in an embedding is essentially a "score" for some quality of the input text. However, here's the important caveat: we don't know precisely what each number represents.

[Figure: arrows label single numbers in the embedding as scores, such as how "formal" the text is and how much it talks about fruit.]

While it's helpful to imagine that one number might represent "how happy the text is" or "how much the text talks about oceans," these are just conceptual examples. The actual meaning of each dimension is learned by the model during training and isn't directly interpretable by humans.
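
A small sketch can hint at why a single number says little by itself. Assume two made-up 2-dimensional embeddings and use the dot product as the measure of how closely they relate (both are assumptions for illustration). Rotating both vectors by the same angle changes every individual number while leaving that relationship intact.

```python
import math


def rotate(vector, angle):
    """Rotate a 2D vector counterclockwise by angle (in radians)."""
    x, y = vector
    cos_a, sin_a = math.cos(angle), math.sin(angle)
    return (x * cos_a - y * sin_a, x * sin_a + y * cos_a)


def dot(u, v):
    """Sum of the products of matching components."""
    return sum(p * q for p, q in zip(u, v))


# Assumption: invented unit-length "embeddings"
a = (0.6, 0.8)
b = (1.0, 0.0)

angle = math.pi / 3  # arbitrary angle
rotated_a, rotated_b = rotate(a, angle), rotate(b, angle)

# The first number of a even flips sign, yet the dot product is unchanged
print(round(a[0], 2), round(rotated_a[0], 2))                    # 0.6 -0.39
print(round(dot(a, b), 6), round(dot(rotated_a, rotated_b), 6))  # 0.6 0.6
```

In this toy case, the useful information is in how the vectors sit relative to each other rather than in any one position of the list.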

VoyageAI for Embeddings

Anthropic doesn't currently offer its own embedding model, so the recommended provider is VoyageAI. You'll need to:

  • Sign up for a separate VoyageAI account
  • Get an API key (free to get started)
  • Add the key to your environment variables

[Figure: the .env file open in an editor with two lines, ANTHROPIC_API_KEY and VOYAGE_API_KEY, each set to "MY_KEY".]

In your .env file, add:

```bash
VOYAGE_API_KEY="your_key_here"
```
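
It can help to confirm the key was actually picked up before making any API calls. Here's a minimal sketch using a hypothetical require_env helper, assuming the .env file has already been loaded into the environment.

```python
import os


def require_env(name: str) -> str:
    """Hypothetical helper: return an environment variable or fail clearly."""
    value = os.environ.get(name, "").strip()
    # Treat a missing value and the unedited placeholder the same way
    if not value or value == "your_key_here":
        raise RuntimeError(f"{name} is not set; check your .env file")
    return value
```

Calling require_env("VOYAGE_API_KEY") right after load_dotenv() turns a missing key into an immediate, readable error.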

Implementation

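First, install the VoyageAI library, along with python-dotenv for reading the .env file (in a Jupyter notebook cell, write %pip instead of pip):

```bash
pip install voyageai python-dotenv
```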

Then set up the client and create a function to generate embeddings:

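```python
from dotenv import load_dotenv
import voyageai

# Load variables from .env; the client reads VOYAGE_API_KEY from the environment
load_dotenv()
client = voyageai.Client()


def generate_embedding(text, model="voyage-3-large", input_type="query"):
    # Use input_type="query" for questions and "document" for text chunks
    # embed() takes a list of texts, so wrap the single text in a list
    result = client.embed([text], model=model, input_type=input_type)
    return result.embeddings[0]
```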
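
Because embed() accepts a list, many chunks can go out in one request, marked with input_type="document" instead of "query". Here's a minimal sketch of that idea. The embed_chunks helper, the batch size, and the StubClient (which returns fake vectors so the example runs offline) are all assumptions.

```python
from types import SimpleNamespace


def embed_chunks(client, chunks, model="voyage-3-large", batch_size=64):
    """Hypothetical helper: embed chunks in batches, preserving their order."""
    # Assumption: 64 is an arbitrary batch size; check the provider's limits
    embeddings = []
    for start in range(0, len(chunks), batch_size):
        batch = chunks[start:start + batch_size]
        result = client.embed(batch, model=model, input_type="document")
        embeddings.extend(result.embeddings)
    return embeddings


class StubClient:
    """Hypothetical offline stand-in for voyageai.Client()."""

    def __init__(self):
        self.calls = 0

    def embed(self, texts, model, input_type):
        self.calls += 1
        # Fake one-number "embedding": the length of each text
        return SimpleNamespace(embeddings=[[float(len(t))] for t in texts])


stub = StubClient()
vectors = embed_chunks(stub, ["a", "bb", "ccc"], batch_size=2)
print(vectors, stub.calls)  # [[1.0], [2.0], [3.0]] 2
```

Passing the real client in place of the stub should give one embedding per chunk, in the same order as the input list.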

[Figure: a notebook cell that reads report.md, chunks it by section and embeds the first chunk, with output starting -0.054, 0.015.]
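
The chunking half of that cell might look like the sketch below. It uses the chunk_by_section function from the course's text chunking lesson, which splits on Markdown "## " headings; the sample text is invented.

```python
import re


def chunk_by_section(document_text):
    pattern = r"\n## "
    return re.split(pattern, document_text)


# Invented text standing in for the contents of report.md
sample = "# Report\n\n## One\nFirst section.\n\n## Two\nSecond section."

chunks = chunk_by_section(sample)
print(len(chunks))  # 3
print(chunks[0])    # prints "# Report" followed by a blank line
```

From there, generate_embedding(chunks[0], input_type="document") would embed the first chunk.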

When you run generate_embedding on a text chunk, you get back the embedding as a list of floating-point numbers. Generating embeddings is quick and straightforward; the real challenge is using them in your RAG pipeline to find the most relevant content.

[Figure: a notebook cell embedding the first chunk of report.md; the output is a long list of decimals starting -0.054, 0.015.]

The next step is learning how to compare embeddings to determine which chunks are most similar to a user's question. That comparison is the core of semantic search.