Now that we've covered the basics of RAG, text chunking, and embeddings, let's walk through the complete RAG pipeline step by step. This example will show you exactly how all these pieces work together to retrieve relevant information and generate responses.

Step 1: Chunk Your Source Text

First, we take our source document and break it into manageable chunks. For this example, we'll use two simple text sections:

  • Section 1: Medical Research - "This year saw significant strides in our understanding of XDR-47, a 'bug' we have not seen before."
  • Section 2: Software Engineering - "This division dedicated significant effort to studying various infection vectors in our distributed systems"
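
One way to produce these two chunks is to split the document at its section headings. The sketch below assumes each section starts with a line beginning with "## ", as in the prompt template in Step 6. The names `document` and `chunk_by_section` are hypothetical and used only for illustration.

```python
import re

# Hypothetical source document: assumes each section starts with a "## " heading line.
document = """## Section 1: Medical Research
This year saw significant strides in our understanding of XDR-47, a 'bug' we have not seen before.

## Section 2: Software Engineering
This division dedicated significant effort to studying various infection vectors in our distributed systems
"""


def chunk_by_section(text: str) -> list[str]:
    """Hypothetical helper: return one chunk per section, heading included."""
    # The lookahead splits just before each heading without consuming it.
    parts = re.split(r"(?m)^(?=## )", text)
    # Drop the empty piece before the first heading and trim whitespace.
    return [part.strip() for part in parts if part.strip()]


chunks = chunk_by_section(document)
print(len(chunks))  # 2
```

Keeping the heading inside each chunk preserves context that can help both the embedding model and the final prompt.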

Step 2: Generate Embeddings

Next, we convert each text chunk into numerical embeddings using an embedding model. To make this easier to understand, let's imagine we have a perfect embedding model that always returns exactly two numbers, and we know what each number represents.

[Figure: The two text chunks pass through an imaginary embedding model that outputs the two-number embeddings described below.]

In our imaginary model:

  • The first number represents how much the text talks about the medical field
  • The second number represents how much the text talks about software engineering

For the medical research section, we might get [0.97, 0.34] - very medical-focused but with some software elements due to the word "bug". For the software engineering section, we get [0.30, 0.97] - heavily software-focused but with medical undertones from "infection vectors".
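
Since this model is imaginary, a minimal stand-in can simply look up the numbers we just chose. The sketch below assumes each chunk contains its section title. `TOY_EMBEDDINGS` and `toy_embed` are hypothetical names, not part of any real embedding API.

```python
# Hypothetical lookup table standing in for the imaginary model.
# Each vector is [medical score, software engineering score].
TOY_EMBEDDINGS = {
    "Medical Research": [0.97, 0.34],
    "Software Engineering": [0.30, 0.97],
}


def toy_embed(chunk: str) -> list[float]:
    """Hypothetical helper: return the fixed vector for a known section title."""
    for title, vector in TOY_EMBEDDINGS.items():
        if title in chunk:
            return list(vector)  # copy so callers cannot modify the table
    raise KeyError("no toy embedding for this chunk")


print(toy_embed("Section 1: Medical Research"))      # [0.97, 0.34]
print(toy_embed("Section 2: Software Engineering"))  # [0.3, 0.97]
```

A real model accepts arbitrary text and returns a much longer vector whose individual numbers usually have no human-readable meaning.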

Normalization

The embedding API typically performs a normalization step that scales each vector to a magnitude (length) of 1.0 without changing its direction. When the API does this for you, you don't need to worry about the math. For our two chunks, this gives the normalized vectors [0.944, 0.331] and [0.295, 0.955].
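
If you're curious where those numbers come from, here is a minimal sketch, assuming standard Euclidean (L2) normalization: divide each number by the vector's length. The `normalize` helper is a hypothetical name.

```python
import math


def normalize(vector: list[float]) -> list[float]:
    """Hypothetical helper: scale a vector to length 1.0 (assumes L2 normalization)."""
    length = math.sqrt(sum(x * x for x in vector))
    if length == 0:
        raise ValueError("cannot normalize a zero vector")
    return [x / length for x in vector]


medical = normalize([0.97, 0.34])
software = normalize([0.30, 0.97])

# Round only for display; keep full precision for later comparisons.
print([round(x, 3) for x in medical])   # [0.944, 0.331]
print([round(x, 3) for x in software])  # [0.295, 0.955]
```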

[Figure: Unit circle with the Medical Research arrow pointing toward "about medicine" and the Software Engineering arrow pointing toward "about software", each 1.0 long.]

We can visualize these embeddings on a unit circle, where each point represents one of our text chunks.
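
Because both vectors have the same length, only their direction differs. This small sketch computes each direction as an angle, assuming the medical score is plotted on the horizontal axis and the software score on the vertical axis. `angle_degrees` is a hypothetical helper name.

```python
import math


def angle_degrees(vector: list[float]) -> float:
    """Hypothetical helper: angle from the medical (horizontal) axis, in degrees."""
    # Assumption: vector = [medical score (x), software score (y)].
    x, y = vector
    return math.degrees(math.atan2(y, x))


print(f"{angle_degrees([0.944, 0.331]):.0f}")  # 19
print(f"{angle_degrees([0.295, 0.955]):.0f}")  # 73
```

The medical chunk sits about 19 degrees from the medical axis, while the software chunk sits about 17 degrees from the software axis.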

[Figure: The embeddings [0.944, 0.331] for medical research and [0.295, 0.955] for software engineering feeding a vector database.]

Step 3: Store in Vector Database

We store these embeddings in a vector database - a database optimized for storing, comparing, and searching long lists of numbers like our embeddings. Each embedding is stored with its source chunk (or a reference to it) so that a search can return the original text.
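
A real vector database adds persistence and indexing, but the core idea can be sketched as a list of text and vector pairs held in memory. `InMemoryVectorStore` and its `add` method are hypothetical and don't mirror any particular product's API.

```python
class InMemoryVectorStore:
    """Hypothetical stand-in for a vector database."""

    def __init__(self, dimensions: int) -> None:
        self.dimensions = dimensions
        # Each record pairs a chunk's text with its embedding.
        self.records: list[tuple[str, list[float]]] = []

    def add(self, text: str, vector: list[float]) -> None:
        # Vectors can only be compared if they all have the same length.
        if len(vector) != self.dimensions:
            raise ValueError(f"expected {self.dimensions} numbers, got {len(vector)}")
        self.records.append((text, list(vector)))


store = InMemoryVectorStore(dimensions=2)
store.add("Section 1: Medical Research", [0.944, 0.331])
store.add("Section 2: Software Engineering", [0.295, 0.955])
print(len(store.records))  # 2
```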

[Figure: The imaginary embedding model embeds the user's question as [0.1, 0.89] - slightly medicine related but focused on software.]

At this point, we pause. All the work so far has been preprocessing that happens ahead of time. Now we wait for a user to submit a query.

Step 4: Process User Query

When a user asks a question like "I'm curious about the company. In particular, what did the software engineering dept do this year?", we run their query through the same embedding model.

[Figure: The "embed user query" and "find closest embeddings" stage, noting that "Company" is slightly medicine related but the query is focused on software.]

This query gets embedded as something like [0.1, 0.89] - low medical score, high software engineering score. After normalization, we get [0.112, 0.993].
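
As a rough sketch, the query follows the same two steps as the chunks: embed, then normalize. Here `embed_query` is a hypothetical function that takes the embedding model as an argument, and the lambda is a stand-in that always returns our imaginary [0.1, 0.89].

```python
import math
from typing import Callable


def embed_query(question: str, embed: Callable[[str], list[float]]) -> list[float]:
    """Hypothetical helper: embed a question and scale it to length 1.0."""
    raw = embed(question)  # must be the same model that embedded the chunks
    length = math.sqrt(sum(x * x for x in raw))
    return [x / length for x in raw]


question = (
    "I'm curious about the company. In particular, "
    "what did the software engineering dept do this year?"
)
# Assumption: the imaginary model returns [0.1, 0.89] for this question.
query_vector = embed_query(question, lambda text: [0.1, 0.89])
print([round(x, 2) for x in query_vector])  # [0.11, 0.99]
```

Using the same model matters: vectors from two different models live in different spaces, so comparing them is not meaningful.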

Step 5: Find Similar Embeddings

We send the user's query embedding to our vector database and ask it to find the most similar stored embeddings.

[Figure: Unit circle where the user query vector nearly overlaps the Software Engineering vector and sits far from Medical Research.]

The database returns the software engineering section because it's the closest match to what the user asked about.
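
A minimal sketch of this lookup is a brute-force search that scores every stored vector and keeps the best ones. It assumes all vectors are normalized, in which case their dot product equals their cosine similarity. The names `records`, `search`, and `top_k` are hypothetical.

```python
import math

# Hypothetical stored records: (chunk text, normalized embedding).
records = [
    ("Section 1: Medical Research", [0.944, 0.331]),
    ("Section 2: Software Engineering", [0.295, 0.955]),
]


def search(query: list[float], stored, top_k: int = 1) -> list[str]:
    """Hypothetical brute-force search: return the top_k best-matching chunk texts."""
    def score(record) -> float:
        # Dot product; assumes both vectors have length 1.0.
        return sum(q * v for q, v in zip(query, record[1]))

    ranked = sorted(stored, key=score, reverse=True)  # highest score first
    return [text for text, _ in ranked[:top_k]]


# Normalize the raw query embedding from Step 4.
length = math.hypot(0.1, 0.89)
query = [0.1 / length, 0.89 / length]

print(search(query, records))  # ['Section 2: Software Engineering']
```

Scoring every record is fine for a handful of chunks. Vector databases often use approximate nearest neighbor indexes to stay fast on large collections.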

How Similarity Works: Cosine Similarity

The vector database uses cosine similarity to determine which embeddings are most similar. This measures the cosine of the angle between two vectors.

[Figure: Unit circle with angle "a" from the user query to Software Engineering and angle "b" from the user query to Medical Research, plus cosine formulas.]
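
As a sketch of the standard definition, let q be the query vector, c a chunk vector, θ the angle between them, and n the number of dimensions (these symbols are our own notation):

$$
\cos\theta = \frac{q \cdot c}{\lVert q \rVert \, \lVert c \rVert} = \frac{\sum_{i=1}^{n} q_i c_i}{\sqrt{\sum_{i=1}^{n} q_i^2} \, \sqrt{\sum_{i=1}^{n} c_i^2}}
$$

When both vectors are normalized, the denominator is 1 and the similarity reduces to the dot product q · c.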

Key points about cosine similarity:

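  • Results range from -1 to 1
  • Values close to 1 mean the vectors point in nearly the same direction (high similarity)
  • Values close to -1 mean the vectors point in nearly opposite directions (very different)
  • 0 means the vectors are perpendicular (no relationship)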

In our example, the cosine similarity between the user query and the software engineering chunk is 0.983 - very high similarity. The similarity with the medical research chunk is only 0.398 - much lower.
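
Here is a minimal sketch of the calculation, using a hypothetical `cosine_similarity` function. It checks the three reference cases from the list of key points, then compares the query to both chunks using the raw (unnormalized) vectors.

```python
import math


def cosine_similarity(a: list[float], b: list[float]) -> float:
    """Hypothetical helper: cosine of the angle between two nonzero vectors."""
    dot = sum(x * y for x, y in zip(a, b))
    length_a = math.sqrt(sum(x * x for x in a))
    length_b = math.sqrt(sum(y * y for y in b))
    return dot / (length_a * length_b)


print(cosine_similarity([1, 0], [2, 0]))   # 1.0  (same direction)
print(cosine_similarity([1, 0], [0, 1]))   # 0.0  (perpendicular)
print(cosine_similarity([1, 0], [-1, 0]))  # -1.0 (opposite direction)

query = [0.1, 0.89]
software_score = cosine_similarity(query, [0.30, 0.97])
medical_score = cosine_similarity(query, [0.97, 0.34])
print(software_score > medical_score)  # True
```

Because the function divides by both lengths, it gives the same result whether or not the vectors were normalized first.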

Cosine Distance

You'll often see "cosine distance" in vector database documentation. It is calculated as (1 - cosine similarity). With cosine distance:

  • Results range from 0 to 2
  • Values close to 0 mean high similarity
  • Larger values mean less similarity

This makes the score behave like an ordinary distance: smaller means closer, so the best match is the one with the lowest value.
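
The sketch below, using a hypothetical `cosine_distance` function, shows that picking the smallest distance selects the same chunk as picking the largest similarity.

```python
import math


def cosine_distance(a: list[float], b: list[float]) -> float:
    """Hypothetical helper: 1 minus the cosine similarity of two nonzero vectors."""
    dot = sum(x * y for x, y in zip(a, b))
    lengths = math.sqrt(sum(x * x for x in a)) * math.sqrt(sum(y * y for y in b))
    return 1 - dot / lengths


chunks = {
    "Medical Research": [0.97, 0.34],
    "Software Engineering": [0.30, 0.97],
}
query = [0.1, 0.89]

# With distance, the best match is the minimum rather than the maximum.
closest = min(chunks, key=lambda name: cosine_distance(query, chunks[name]))
print(closest)  # Software Engineering
```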

Step 6: Create the Final Prompt

Finally, we take the user's question and the most relevant text chunk we found, combine them into a prompt, and send it to Claude for a response.

[Figure: The user's question and the retrieved software engineering chunk feeding the prompt template quoted below.]

The prompt might look like:

Answer the user's question about the financial document.

<user_question>
How many bugs did engineers fix this year?
</user_question>

<report>
## Section 2: Software Engineering
This division dedicated significant effort to studying various infection vectors in our distributed systems
</report>
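
One simple way to assemble this prompt is to fill the template with the question and the retrieved text. In this sketch, `build_prompt` is a hypothetical helper, and joining multiple chunks with a blank line is an assumption for the case where the search returns more than one result.

```python
def build_prompt(question: str, retrieved_chunks: list[str]) -> str:
    """Hypothetical helper: combine the question and retrieved text into one prompt."""
    # Assumption: multiple chunks are separated by a blank line.
    report = "\n\n".join(retrieved_chunks)
    return (
        "Answer the user's question about the financial document.\n\n"
        f"<user_question>\n{question}\n</user_question>\n\n"
        f"<report>\n{report}\n</report>"
    )


chunk = (
    "## Section 2: Software Engineering\n"
    "This division dedicated significant effort to studying various "
    "infection vectors in our distributed systems"
)
prompt = build_prompt("What did the software engineering dept do this year?", [chunk])
print(prompt)
```

The resulting string is what you would send to Claude as the user message. The tags keep the question clearly separated from the retrieved context.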

And that's the complete RAG pipeline! The system retrieved the most relevant chunk based on semantic similarity and passed it to Claude as context, so the response can be grounded in the source document.