When building MCP servers, you need a way to test your functionality without connecting to a full application. The Python MCP SDK includes a built-in browser-based inspector that lets you debug and test your server in real-time.

Starting the Inspector

First, make sure your Python environment is activated (check your project's README for the exact command). Then run the inspector with:

bash
mcp dev mcp_server.py

This starts a development server on port 6277 and gives you a local URL to open in your browser. The inspector interface will load, showing the MCP Inspector dashboard.

MCP Inspector dashboard before connecting: transport type STDIO, command uv, a "Connect" button and status "Disconnected".
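
If an earlier inspector session is still running, it may be holding the port. Here is a minimal sketch for checking that before you run the command, assuming your version also listens on port 6277 on localhost. The helper port_in_use is hypothetical and is not part of the SDK.

```python
import socket

# Assumption: your inspector version still uses this port.
INSPECTOR_PORT = 6277


def port_in_use(port: int, host: str = "localhost") -> bool:
    """Hypothetical helper: True if something accepts TCP connections on host:port."""
    try:
        # A successful connection means another process is already listening.
        with socket.create_connection((host, port), timeout=1.0):
            return True
    except OSError:
        # Refused or timed out: treat the port as free.
        return False


state = "in use" if port_in_use(INSPECTOR_PORT) else "free"
print(f"Port {INSPECTOR_PORT} is {state}")
```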

Important Note About the Interface

The screenshots here and the video show version 1 of the inspector, but mcp dev now starts version 2, which needs Node.js 22.19 or later. Version 2 differs in three ways:

  • You turn on the switch on your server's card instead of clicking "Connect"
  • The Tools tab lists your tools automatically, so there is no "List Tools" button
  • "Run Tool" is called "Execute Tool"
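
You can confirm the Node.js requirement before starting the inspector. This is a minimal sketch, assuming node is on your PATH and node --version prints a string such as "v22.19.0". The helper meets_minimum is hypothetical.

```python
import shutil
import subprocess

MINIMUM = (22, 19)  # (major, minor) required by inspector version 2


def meets_minimum(version: str, minimum: tuple = MINIMUM) -> bool:
    """Hypothetical helper: compare a string like 'v22.19.0' with (major, minor)."""
    major, minor = version.strip().lstrip("v").split(".")[:2]
    return (int(major), int(minor)) >= minimum


if shutil.which("node") is None:
    print("Node.js was not found on PATH")
else:
    # Assumption: the output has the form vMAJOR.MINOR.PATCH.
    found = subprocess.run(
        ["node", "--version"], capture_output=True, text=True, check=True
    ).stdout.strip()
    print(found, "is new enough" if meets_minimum(found) else "is too old")
```

The comparison uses integers because comparing the strings directly would rank "22.9" above "22.19".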

Connecting and Testing Tools

Click the "Connect" button on the left side to start your MCP server. Once connected, you'll see a navigation bar with sections for Resources, Prompts, Tools, and other features.

MCP inspector after connecting, showing Connected status and tabs Resources, Prompts, Tools, Ping, Sampling and Roots.
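
With the STDIO transport, connecting means launching your server as a child process and exchanging JSON-RPC messages, one per line, over its standard input and output. The following is a rough sketch of that exchange using a ping request. STUB_SERVER and ping_over_stdio are hypothetical stand-ins, and the sketch skips the initialization handshake and long-lived process of a real session.

```python
import json
import subprocess
import sys

# Hypothetical stand-in for a server: answers one request, then exits.
STUB_SERVER = """
import json, sys
request = json.loads(sys.stdin.readline())
print(json.dumps({"jsonrpc": "2.0", "id": request["id"], "result": {}}))
"""


def ping_over_stdio(command: list) -> dict:
    """Hypothetical helper: send one ping line to a child process, parse the reply."""
    message = {"jsonrpc": "2.0", "id": 1, "method": "ping"}
    done = subprocess.run(
        command,
        input=json.dumps(message) + "\n",  # one JSON message per line
        capture_output=True,
        text=True,
        timeout=10,
        check=True,
    )
    return json.loads(done.stdout.splitlines()[0])


reply = ping_over_stdio([sys.executable, "-c", STUB_SERVER])
print(reply)  # {'jsonrpc': '2.0', 'id': 1, 'result': {}}
```

Because standard output carries the protocol messages, send your server's debug output to standard error instead.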

To test your tools:

  • Open the Tools tab
  • Click "List Tools" to see all available tools
  • Select a tool to open its testing interface
  • Fill in the required parameters
  • Click "Run Tool" to execute and see results

MCP Inspector Tools tab listing the tools read_doc_contents and edit_document, each with a short description.
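
Listing and running tools correspond to the MCP methods tools/list and tools/call. This minimal sketch builds the two requests so you can see where the form fields end up. The helper make_request is hypothetical, and the parameter name doc_id is an assumption; your tool's input schema defines the real name.

```python
import itertools
import json

_ids = itertools.count(1)  # each request needs its own id


def make_request(method: str, params: dict = None) -> dict:
    """Hypothetical helper: build a JSON-RPC 2.0 request."""
    request = {"jsonrpc": "2.0", "id": next(_ids), "method": method}
    if params is not None:
        request["params"] = params
    return request


# Ask the server which tools it offers.
list_tools = make_request("tools/list")

# Run one tool; the values typed into the form become "arguments".
run_tool = make_request(
    "tools/call",
    {
        "name": "read_doc_contents",
        "arguments": {"doc_id": "deposition.md"},  # "doc_id" is an assumed name
    },
)

print(json.dumps(list_tools))
print(json.dumps(run_tool))
```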

Testing Document Operations

For example, to test the document reading tool, enter a document ID (such as "deposition.md") and run the tool. The inspector shows the status of the call along with any content the tool returned.

MCP Inspector result for read_doc_contents on "deposition.md": "Success" and text starting "A report deposition covers".
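
An MCP tool result carries a list of content items and an isError flag. As a rough sketch of how a read succeeds or fails, the code below builds that shape by hand from an in-memory dictionary. The docs dictionary, its placeholder text, the doc_id parameter, and call_read_tool are all assumptions; in a real server the SDK builds the result for you.

```python
# Hypothetical in-memory store with placeholder text.
docs = {"deposition.md": "Placeholder text for the deposition."}


def call_read_tool(doc_id: str) -> dict:
    """Hypothetical helper: look up a document and wrap it as a tool result."""
    found = doc_id in docs
    text = docs[doc_id] if found else f"Document {doc_id} not found"
    return {
        "content": [{"type": "text", "text": text}],
        "isError": not found,  # marks the call as failed for the client
    }


ok = call_read_tool("deposition.md")
missing = call_read_tool("missing.md")  # hypothetical ID that does not exist
print(ok["isError"], missing["isError"])  # False True
```

Trying an unknown ID in the inspector is a quick way to check that your error message is readable.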

You can also chain tool calls so that one checks the effect of another. For instance, after replacing text in a document with the edit tool, run the read tool again to confirm the change was applied.
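
The edit-then-read check can be sketched with plain functions standing in for the two tools. The tool names come from the screenshots; the in-memory docs dictionary, its placeholder text, and the parameter names doc_id, old_str, and new_str are assumptions.

```python
# Hypothetical in-memory store with placeholder text.
docs = {"deposition.md": "Draft placeholder text."}


def read_doc_contents(doc_id: str) -> str:
    """Stand-in for the read tool (parameter name is assumed)."""
    return docs[doc_id]


def edit_document(doc_id: str, old_str: str, new_str: str) -> None:
    """Stand-in for the edit tool (parameter names are assumed)."""
    docs[doc_id] = docs[doc_id].replace(old_str, new_str)


before = read_doc_contents("deposition.md")
edit_document("deposition.md", "Draft", "Final")
after = read_doc_contents("deposition.md")  # read again to confirm the edit

print(before)  # Draft placeholder text.
print(after)   # Final placeholder text.
```

The second read matters because str.replace raises no error when the old text is absent, so an edit written this way can finish cleanly without changing anything.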

Development Workflow

The inspector creates an efficient development loop:

  • Make changes to your MCP server code
  • Reconnect in the inspector so the server restarts with the new code
  • Test individual tools through the inspector
  • Verify results without needing a full application setup
  • Debug issues in isolation

The inspector becomes more valuable as your MCP servers grow more complex. You don't have to wire your server up to Claude or another application just to test basic functionality, which keeps each change-and-test cycle short and focused on the server itself.