Important Note: Tool version strings for all model versions can be found here: https://platform.claude.com/docs/en/agents-and-tools/tool-use/text-editor-tool

Claude comes with a built-in tool whose schema you don't need to write from scratch: the text editor tool. This tool lets Claude work with files and directories much as you would in a standard text editor.

What the Text Editor Tool Can Do

The text editor tool lets Claude request these file operations:

  • View file or directory contents
  • View specific ranges of lines in a file
  • Replace text in a file
  • Create new files
  • Insert text at specific lines in a file
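To make these capabilities concrete, here is a rough sketch of the input Claude might send for each one. The file contents are made up for illustration.

```python
EXAMPLE_INPUTS = {
    "view a file or directory": {"command": "view", "path": "./main.py"},
    "view a line range": {
        "command": "view",
        "path": "./main.py",
        "view_range": [1, 10],  # start and end line, 1-indexed
    },
    "replace text": {
        "command": "str_replace",
        "path": "./main.py",
        "old_str": "def greeting",
        "new_str": "def greet",
    },
    "create a file": {
        "command": "create",
        "path": "./test.py",
        "file_text": "import main\n",
    },
    "insert text": {
        "command": "insert",
        "path": "./main.py",
        "insert_line": 0,  # 0 means the start of the file
        "insert_text": "# Entry point\n",
    },
}

# Five capabilities map onto four commands, because "view" covers two of them.
commands = sorted({item["command"] for item in EXAMPLE_INPUTS.values()})
print(commands)  # ['create', 'insert', 'str_replace', 'view']
```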

Only the tool's schema is built into Claude; you provide the implementation that performs each operation.

Once that implementation is in place, Claude can read, write, and modify code in a project, which lets it take on many of the day-to-day tasks of a software engineer.

Understanding the Implementation Requirements

Here's the part that can be confusing: the tool schema is built into Claude, but the implementation is not. Think of it this way: Claude knows how to ask for file operations, but you need to write the code that performs them.

[Figure: the text_editor_tool_schema JSON schema and a "Function" box showing three question marks, the function you must write.]

When you define your own tools, you write both the JSON schema and the function implementation. With the text editor tool, Claude already knows the schema, so you only write the functions that handle its requests to create files, read directories, replace text, and so on.
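A minimal sketch of such an implementation follows. The TextEditor class is hypothetical, and the output format (numbered lines) is one reasonable choice rather than a requirement.

```python
import tempfile
from pathlib import Path


class TextEditor:
    """Hypothetical handler for text editor requests, confined to one directory."""

    def __init__(self, root):
        self.root = Path(root).resolve()

    def _resolve(self, path):
        # Reject paths that escape the root, such as "../secret" or "/etc/passwd".
        target = (self.root / path).resolve()
        if target != self.root and self.root not in target.parents:
            raise ValueError(f"Path is outside the working directory: {path}")
        return target

    def run(self, tool_input):
        command = tool_input["command"]
        target = self._resolve(tool_input["path"])

        if command == "view":
            if target.is_dir():
                return "\n".join(sorted(p.name for p in target.iterdir()))
            lines = target.read_text(encoding="utf-8").splitlines()
            start, end = tool_input.get("view_range", [1, -1])
            # Treat -1 as "to the end" and clamp the range to the file length.
            end = len(lines) if end == -1 else min(end, len(lines))
            return "\n".join(
                f"{n}: {lines[n - 1]}" for n in range(max(start, 1), end + 1)
            )

        if command == "create":
            target.parent.mkdir(parents=True, exist_ok=True)
            target.write_text(tool_input["file_text"], encoding="utf-8")
            return f"Created {tool_input['path']}"

        if command == "str_replace":
            text = target.read_text(encoding="utf-8")
            old, new = tool_input["old_str"], tool_input.get("new_str", "")
            # Require exactly one match so the edit location is unambiguous.
            count = text.count(old)
            if count != 1:
                raise ValueError(f"Expected exactly one match, found {count}")
            target.write_text(text.replace(old, new), encoding="utf-8")
            return "Replaced 1 occurrence"

        if command == "insert":
            lines = target.read_text(encoding="utf-8").splitlines()
            new = tool_input["insert_text"]
            at = tool_input["insert_line"]  # insert after this line; 0 is the top
            lines[at:at] = new.splitlines()
            target.write_text("\n".join(lines) + "\n", encoding="utf-8")
            return f"Inserted text after line {at}"

        raise ValueError(f"Unknown command: {command}")


# Create a file, edit it, and view the result in a throwaway directory.
with tempfile.TemporaryDirectory() as workdir:
    editor = TextEditor(workdir)
    editor.run({"command": "create", "path": "main.py",
                "file_text": "def greeting():\n    pass\n"})
    editor.run({"command": "str_replace", "path": "main.py",
                "old_str": "pass", "new_str": "return 'hi'"})
    viewed = editor.run({"command": "view", "path": "main.py"})
    print(viewed)
```

Confining every path to one root directory matters because the paths come from model output, so they should be treated as untrusted input.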

Schema Versions

Although the full schema is built into Claude, you still need to include a small schema stub in each request. The stub's type and name depend on which Claude model you're using:

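```python
def get_text_edit_schema(model):
    """Return the text editor schema stub for the given model ID."""
    if model.startswith("claude-3"):
        # Claude 3 model IDs use the older version string and tool name.
        return {
            "type": "text_editor_20250124",
            "name": "str_replace_editor",
        }
    # All other model IDs use the newer version string and tool name.
    return {
        "type": "text_editor_20250728",
        "name": "str_replace_based_edit_tool",
    }
```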

[Figure: code editor with main.py open, containing only the function header "def greeting" and an empty line 2.]

Claude recognizes the stub and expands it into the full text editor tool specification behind the scenes, so you never describe the tool's parameters yourself.
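The sketch below puts the stub next to an ordinary custom tool in a request's tools list to show how little the stub needs. The build_request helper, the get_current_time tool, the model ID, and the max_tokens value are all placeholders for illustration.

```python
# The stub carries only a version string and a name.
text_editor_stub = {
    "type": "text_editor_20250728",
    "name": "str_replace_based_edit_tool",
}

# Hypothetical custom tool: here you describe the parameters yourself.
custom_tool = {
    "name": "get_current_time",
    "description": "Return the current time in the given time zone.",
    "input_schema": {
        "type": "object",
        "properties": {"timezone": {"type": "string"}},
        "required": ["timezone"],
    },
}


def build_request(model, prompt, tools):
    """Hypothetical helper that assembles the arguments for a Messages request."""
    return {
        "model": model,
        "max_tokens": 1024,  # arbitrary example value
        "tools": tools,
        "messages": [{"role": "user", "content": prompt}],
    }


request = build_request(
    "your-model-id",  # placeholder; substitute a real model ID
    "Open the ./main.py file and summarize its contents",
    [text_editor_stub, custom_tool],
)
```

With the Anthropic Python SDK, a dictionary like this could be sent with client.messages.create(**request).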

Practical Example

Let's see the text editor tool in action. When you ask Claude to work with files, it will use the tool to read, modify, and create files as needed.

For example, if you ask Claude to "Open the ./main.py file and summarize its contents", Claude will typically:

  1. Use the text editor tool to request a view of the file
  2. Read the contents that your implementation returns
  3. Provide you with a summary
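Those steps form a request and response loop, sketched below. To keep it runnable offline, fake_send is a scripted stand-in for a real API call and run_tool reads from an in-memory dictionary; both are hypothetical, as are the tool ID and the turn limit. The tool_use and tool_result block shapes follow the Messages API, written here as plain dictionaries.

```python
def run_conversation(send, run_tool, prompt, max_turns=10):
    """Call the model until it stops requesting tools, then return its text."""
    messages = [{"role": "user", "content": prompt}]
    for _ in range(max_turns):  # arbitrary cap to avoid looping forever
        response = send(messages)
        messages.append({"role": "assistant", "content": response["content"]})
        if response["stop_reason"] != "tool_use":
            return "".join(
                block["text"] for block in response["content"]
                if block["type"] == "text"
            )
        results = []
        for block in response["content"]:
            if block["type"] != "tool_use":
                continue
            try:
                output, is_error = run_tool(block["input"]), False
            except Exception as exc:
                # Report failures back to the model instead of crashing.
                output, is_error = f"Error: {exc}", True
            results.append({
                "type": "tool_result",
                "tool_use_id": block["id"],  # links the result to its request
                "content": output,
                "is_error": is_error,
            })
        messages.append({"role": "user", "content": results})
    raise RuntimeError("Too many tool turns")


FILES = {"./main.py": "def greeting"}  # hypothetical in-memory file system


def run_tool(tool_input):
    # Hypothetical handler: returns the stored contents for the requested path.
    return FILES[tool_input["path"]]


def fake_send(messages):
    # Scripted stand-in: first ask to view the file, then echo what came back.
    if len(messages) == 1:
        return {"stop_reason": "tool_use", "content": [{
            "type": "tool_use",
            "id": "toolu_example",
            "name": "str_replace_based_edit_tool",
            "input": {"command": "view", "path": "./main.py"},
        }]}
    seen = messages[-1]["content"][0]["content"]
    return {"stop_reason": "end_turn",
            "content": [{"type": "text", "text": f"main.py contains: {seen}"}]}


summary = run_conversation(fake_send, run_tool, "Summarize ./main.py")
print(summary)  # main.py contains: def greeting
```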

You can take this further by asking Claude to modify files. For instance: "Open the ./main.py file and write out a function to calculate pi to the 5th digit. Then create a ./test.py file to test your implementation."

Claude will typically:

  1. View the existing main.py file
  2. Replace its contents with a new version that includes the pi calculation function
  3. Create a test.py file with unit tests for that function
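Claude's output will vary from run to run, but one plausible result is sketched below, with both files combined into a single block. It assumes "the 5th digit" means five decimal places, uses Machin's formula as one possible method, and the function names are hypothetical.

```python
# main.py (hypothetical contents)
def arctan_series(x, tolerance=1e-12):
    """Approximate arctan(x) for |x| < 1 with x - x^3/3 + x^5/5 - ..."""
    total, power, n = 0.0, x, 0
    while abs(power) > tolerance:
        total += power / (2 * n + 1)
        power *= -x * x  # next odd power of x, with alternating sign
        n += 1
    return total


def calculate_pi(digits=5):
    """Machin's formula: pi = 16*arctan(1/5) - 4*arctan(1/239)."""
    value = 16 * arctan_series(1 / 5) - 4 * arctan_series(1 / 239)
    return round(value, digits)  # assumes "digits" means decimal places


# test.py (hypothetical; as a separate file it would import from main)
def test_calculate_pi():
    assert calculate_pi() == 3.14159
    assert calculate_pi(2) == 3.14


test_calculate_pi()
print(calculate_pi())  # 3.14159
```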

Why Use the Text Editor Tool?

You might wonder why this tool exists when modern code editors already have AI assistants built in. The text editor tool becomes valuable in scenarios where:

  • You're building applications that need to programmatically edit files
  • You're working in environments without access to full-featured code editors
  • You want to integrate file editing capabilities directly into your Claude-powered applications

In short, the text editor tool lets you replicate much of the functionality of an AI-powered code editor within your own applications. Because you write the implementation, you have fine-grained control over how Claude interacts with your file system.
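As one illustration of that control, the sketch below checks each request against a simple policy before running it. The check_policy function, its rules, and the command names are assumptions for illustration, and the check does not replace confining paths to a working directory.

```python
from pathlib import PurePosixPath

# Assumed names of the commands that modify files.
WRITE_COMMANDS = {"create", "str_replace", "insert"}


def check_policy(tool_input, read_only=False, writable_suffixes=(".py",)):
    """Hypothetical policy: return a refusal message, or None to allow the request."""
    if tool_input["command"] not in WRITE_COMMANDS:
        return None  # non-write commands such as "view" are always allowed
    if read_only:
        return "This workspace is read-only."
    suffix = PurePosixPath(tool_input["path"]).suffix
    if suffix not in writable_suffixes:
        return f"Writes to '{suffix}' files are not allowed."
    return None


print(check_policy({"command": "create", "path": "./test.py"}))  # None
print(check_policy({"command": "create", "path": "./notes.txt"}))
# Writes to '.txt' files are not allowed.
```

A refusal message can be sent back as an error tool result, which tells Claude why the edit did not happen and gives it a chance to try another approach.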