Important note: Your organization must enable the Web Search tool in the settings console before you can use it. You can find this setting here: https://platform.claude.com/settings/capabilities

Claude includes a built-in web search tool that lets it search the internet for current or specialized information when answering user questions. With custom tools, you write and run the implementation yourself. With web search, the entire search process is handled for you: you only provide a short schema to enable it.

[Figure: Our server asks about the latest quantum computing developments, then Claude searches the web and answers from three results.]

Setting Up the Web Search Tool

To use the web search tool, you create a schema object with these required fields:

python
web_search_schema = {
    "type": "web_search_20250305",  # versioned identifier for the built-in tool
    "name": "web_search",
    "max_uses": 5,                  # at most 5 searches per request
}

The max_uses field caps how many searches Claude can perform in a single request. Each search returns multiple results, but Claude may run follow-up searches based on what it finds, so the cap keeps the number of searches under control.
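
To see the difference between searches and results, here is a minimal sketch that counts both in a response. The sample content is made up and trimmed down, the count_usage helper is hypothetical, and the block type strings are assumed to match the API's JSON format.

```python
MAX_USES = 5

# Made-up, trimmed response content: two searches, five results in total.
# Assumption: the "type" strings match the API's JSON block types.
content = [
    {"type": "server_tool_use", "input": {"query": "quantum computing news"}},
    {"type": "web_search_tool_result", "content": [{"title": "A"}, {"title": "B"}, {"title": "C"}]},
    {"type": "server_tool_use", "input": {"query": "quantum error correction"}},
    {"type": "web_search_tool_result", "content": [{"title": "D"}, {"title": "E"}]},
]


def count_usage(blocks):
    """Hypothetical helper: return (number of searches, number of results)."""
    searches = sum(1 for b in blocks if b["type"] == "server_tool_use")
    results = sum(
        len(b["content"]) for b in blocks if b["type"] == "web_search_tool_result"
    )
    return searches, results


searches, results = count_usage(content)
print(searches, results)    # 2 5
print(MAX_USES - searches)  # 3 searches left unused
```

Only the two searches count against max_uses. The five results do not.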

How the Response Works

When Claude uses the web search tool, the response contains several types of blocks:

  • Text blocks - Claude's explanation of what it's doing, and its answer
  • ServerToolUseBlock - Shows the exact search query Claude used
  • WebSearchToolResultBlock - Contains the results of one search
  • WebSearchResultBlock - A single result with a title and URL, nested inside a WebSearchToolResultBlock
  • Citations - Source excerpts attached to a text block that support Claude's statements

[Figure: Response blocks with Claude's query "best exercises building leg muscle strength scientific research" and a nih.gov result.]

The response structure lets you see exactly what Claude searched for and which sources it found. Citations include the specific text Claude used to support its answers, along with the source URLs.
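
One way to inspect a response is to walk through its blocks and collect the queries, sources, and citations. This is a minimal sketch that assumes the blocks are plain dictionaries and that the field names (input, content, citations, cited_text) match the API's JSON format. The summarize helper and the sample values are placeholders.

```python
def summarize(blocks):
    """Hypothetical helper: collect queries, source URLs, and citations."""
    summary = {"queries": [], "sources": [], "citations": []}
    for block in blocks:
        if block["type"] == "server_tool_use":
            summary["queries"].append(block["input"]["query"])
        elif block["type"] == "web_search_tool_result":
            # Assumption: a failed search holds an error object instead of a list.
            if isinstance(block["content"], list):
                summary["sources"].extend(r["url"] for r in block["content"])
        elif block["type"] == "text":
            # Text blocks without citations may omit the key or set it to None.
            for c in block.get("citations") or []:
                summary["citations"].append((c["url"], c["cited_text"]))
    return summary


# Placeholder content; the URL, title, and text are not real search output.
blocks = [
    {"type": "text", "text": "I'll search for that.", "citations": None},
    {"type": "server_tool_use", "input": {"query": "leg strength exercises"}},
    {
        "type": "web_search_tool_result",
        "content": [{"title": "Sample page", "url": "https://example.org/a"}],
    },
    {
        "type": "text",
        "text": "A supported claim.",
        "citations": [{"url": "https://example.org/a", "cited_text": "Sample quote."}],
    },
]

print(summarize(blocks)["queries"])  # ['leg strength exercises']
```

If you use the Python SDK, the blocks arrive as objects rather than dictionaries, so you would read the same fields as attributes (block.type, block.citations) or convert the response to a dictionary first.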

Restricting Search Domains

You can limit searches to specific domains using the allowed_domains field. This is particularly useful when you want reliable, authoritative sources:

python
web_search_schema = {
    "type": "web_search_20250305",
    "name": "web_search",
    "max_uses": 5,
    "allowed_domains": ["nih.gov"],  # only return results from this domain
}

For example, when asking for medical or exercise advice, restricting searches to nih.gov (the domain that hosts PubMed) steers Claude toward published research and away from unvetted blog content.
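
The filtering happens on the API side, but you may want to confirm in your own tests that returned URLs fall inside your list. The sketch below assumes that an allowed domain also covers its subdomains. The is_allowed helper is hypothetical and is not the API's own matching logic.

```python
from urllib.parse import urlparse


def is_allowed(url, allowed_domains):
    """Hypothetical check: is the URL's host an allowed domain or a subdomain of one?"""
    host = urlparse(url).hostname or ""
    # Assumption: "nih.gov" also covers subdomains such as pubmed.ncbi.nlm.nih.gov.
    # The leading dot keeps "notnih.gov" from matching "nih.gov".
    return any(host == d or host.endswith("." + d) for d in allowed_domains)


print(is_allowed("https://pubmed.ncbi.nlm.nih.gov/", ["nih.gov"]))  # True
print(is_allowed("https://notnih.gov/", ["nih.gov"]))               # False
```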

[Figure: PubMed home page with a search box and a note that it comprises more than 38 million citations for biomedical literature.]

Rendering Search Results

Each block type in the response maps to a different part of your UI:

  • Render text blocks as regular content
  • Display web search results as a list of sources at the top
  • Show citations inline with the text, including the source domain, page title, URL, and quoted text

[Figure: Six nih.gov source cards at the top, then an Introduction paragraph ending in an inline citation of ncbi.nlm.nih.gov.]

This layout shows users how Claude arrived at its answer and which sources it used. Because each citation ties a specific statement to a specific source, users can check the claims for themselves, which builds trust in the responses.
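
The three rendering rules can be sketched as a plain-text renderer. It assumes dictionary blocks whose field names (title, url, cited_text) match the API's JSON format. The render function, the bracketed citation style, and the sample values are illustrative choices, not a required format.

```python
from urllib.parse import urlparse


def render(blocks):
    """Hypothetical renderer: source list first, then text with inline citations."""
    sources = {}  # url -> title; keying by URL removes duplicates across searches
    body = []
    for block in blocks:
        if block["type"] == "web_search_tool_result":
            # Assumption: a failed search holds an error object instead of a list.
            if isinstance(block["content"], list):
                for result in block["content"]:
                    sources[result["url"]] = result["title"]
        elif block["type"] == "text":
            body.append(block["text"])
            for c in block.get("citations") or []:
                domain = urlparse(c["url"]).hostname
                quote = c["cited_text"]
                body.append(f' [{domain}: {c["title"]}, {c["url"]}, "{quote}"]')
    source_lines = [f"- {title} ({url})" for url, title in sources.items()]
    return "\n".join(["Sources:", *source_lines, "", "".join(body)])


# Placeholder content; not real search output.
page = {"title": "Sample page", "url": "https://example.org/a"}
blocks = [
    {"type": "web_search_tool_result", "content": [page]},
    {
        "type": "text",
        "text": "A supported claim.",
        "citations": [{**page, "cited_text": "Sample quote."}],
    },
]

print(render(blocks))
```

In a web UI you would swap the strings for source cards and links, but the two-part layout stays the same.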

Practical Usage

The web search tool works best for:

  • Current events and recent developments
  • Specialized information not in Claude's training data
  • Fact-checking and finding authoritative sources
  • Research tasks requiring up-to-date information

Include the schema in the tools array of your API call, and Claude decides on its own when a web search would help answer the user's question.
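
Here is a minimal sketch of such a call, assuming client is an Anthropic Python SDK client created with anthropic.Anthropic(). The ask_with_search helper and the max_tokens value are illustrative, and the model name is left for you to supply.

```python
web_search_schema = {
    "type": "web_search_20250305",
    "name": "web_search",
    "max_uses": 5,
}


def ask_with_search(client, model, question):
    """Hypothetical helper: ask a question with web search enabled, return the text.

    Assumption: client is an anthropic.Anthropic() instance.
    """
    response = client.messages.create(
        model=model,
        max_tokens=1024,  # illustrative limit
        messages=[{"role": "user", "content": question}],
        tools=[web_search_schema],  # Claude chooses whether to search
    )
    # Keep only the text blocks; search queries and results are skipped here.
    return "".join(b.text for b in response.content if b.type == "text")
```

Unlike with a custom tool, your code never runs the search or sends back a tool result. If you also want to show sources and citations, return response.content instead of the joined text.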