When building AI applications with Claude, you'll often need to give it access to real-time information or the ability to perform actions. This is where tool functions come in: they're Python functions that Claude can ask your application to run when it needs additional data to help users.
We'll be implementing three essential tools: one to get the current date and time, one to add a duration to a date, and one to set a reminder. Let's start with the first one.
What Are Tool Functions?
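A tool function is a plain Python function that your application runs when Claude decides it needs extra information to help a user. Claude doesn't execute the code itself: it requests a tool by name, your code calls the function, and the result is sent back to Claude. For example, if someone asks "What time is it?", Claude would request your date/time tool to get the current time.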
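To make the "What time is it?" case concrete, here is a minimal sketch of how an application might run a tool on Claude's behalf. The names get_time, TOOLS, and run_tool are hypothetical, and the request dictionary is a simplified stand-in for what Claude would actually send.

```python
from datetime import datetime


def get_time():
    """Hypothetical tool: return the current local time as HH:MM."""
    return datetime.now().strftime("%H:%M")


# Hypothetical registry mapping tool names to plain Python functions.
TOOLS = {"get_time": get_time}


def run_tool(tool_name, tool_input):
    """Hypothetical helper: look up the requested tool and call it."""
    tool_function = TOOLS[tool_name]
    # Pass the requested arguments as keyword arguments.
    return tool_function(**tool_input)


# Assumption: a simplified stand-in for a tool request from Claude.
request = {"name": "get_time", "input": {}}
print(run_tool(request["name"], request["input"]))
```

The tool itself knows nothing about Claude, so you can call and test it like any other function.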
A weather lookup is another typical tool function. A well-written one validates its inputs and provides clear error messages, both of which are important best practices.
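One way such a weather tool could look is sketched here. The function name get_weather, its location and unit parameters, and the hard-coded temperatures are all assumptions for illustration; a real tool would query a weather service instead.

```python
# Placeholder values for illustration only, not real weather data.
SAMPLE_TEMPERATURES_C = {"paris": 20.0, "tokyo": 25.0}


def get_weather(location, unit="celsius"):
    """Hypothetical tool: return the temperature for a location."""
    # Reject missing or whitespace-only locations.
    if not location or not location.strip():
        raise ValueError("Location cannot be empty")
    # List the accepted values so the caller knows how to fix the request.
    if unit not in ("celsius", "fahrenheit"):
        raise ValueError("unit must be 'celsius' or 'fahrenheit'")

    key = location.strip().lower()
    if key not in SAMPLE_TEMPERATURES_C:
        raise ValueError(f"No weather data available for '{location}'")

    temperature = SAMPLE_TEMPERATURES_C[key]
    if unit == "fahrenheit":
        temperature = temperature * 9 / 5 + 32
    return {"location": location.strip(), "temperature": temperature, "unit": unit}


print(get_weather("Paris", unit="fahrenheit")["temperature"])  # 68.0
```

Each check raises an error that names the problem, rather than failing later with something opaque like a KeyError.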
Best Practices for Tool Functions
When writing tool functions, follow these guidelines:
- Use descriptive names: Both your function name and parameter names should clearly indicate their purpose
- Validate inputs: Check that required parameters aren't empty or invalid, and raise errors when they are
- Provide meaningful error messages: Claude can see error messages and might retry the function call with corrected parameters
Validation is particularly important because Claude can adjust its next request based on the errors you send back. If your function raises a clear error like "Location cannot be empty" and your application passes that message to Claude, it might call the function again with a proper location value.
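For Claude to see an error, the application has to catch it and return the message instead of crashing. This is a minimal sketch of that idea, assuming a hypothetical lookup_city tool and a hypothetical call_tool_safely helper. The result dictionary is simplified, and the retry is simulated by hand rather than produced by Claude.

```python
def lookup_city(location):
    """Hypothetical tool that validates its only input."""
    if not location:
        raise ValueError("Location cannot be empty")
    return f"Looked up {location}"


def call_tool_safely(tool_function, tool_input):
    """Hypothetical helper: run a tool and turn errors into a result."""
    try:
        return {"content": tool_function(**tool_input), "is_error": False}
    except (ValueError, TypeError) as error:
        # ValueError comes from validation; TypeError covers wrong argument names.
        return {"content": str(error), "is_error": True}


# First attempt: invalid input, so the error text becomes the result.
first = call_tool_safely(lookup_city, {"location": ""})
print(first["content"])  # Location cannot be empty

# Simulated retry with a corrected argument.
second = call_tool_safely(lookup_city, {"location": "Paris"})
print(second["content"])  # Looked up Paris
```

Since the error text is what Claude gets to work with, a specific message is far more useful than a generic "something went wrong".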
Building Your First Tool Function
Let's create a function to get the current date and time. This function will accept a date format parameter so Claude can request the time in different formats:

    from datetime import datetime


    def get_current_datetime(date_format="%Y-%m-%d %H:%M:%S"):
        # Reject an empty format with a message Claude can act on
        if not date_format:
            raise ValueError("date_format cannot be empty")
        return datetime.now().strftime(date_format)

This function uses Python's datetime module to get the current local time and format it according to the provided format string. The default format gives us year-month-day hour:minute:second.
You can test it with different formats:

    # Default format, e.g. "2024-01-15 14:30:25"
    get_current_datetime()

    # Just hour and minute, e.g. "14:30"
    get_current_datetime("%H:%M")

The validation check rejects an empty string for the date format. Claude is unlikely to make this specific mistake, but the check demonstrates the pattern: validate inputs and raise error messages that help Claude correct its request.
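Because the current time keeps changing, it can help to check the format strings against a fixed moment and to trigger the validation on purpose. This small sketch repeats the function so it runs on its own; the fixed_time variable is an assumption chosen to match the sample outputs.

```python
from datetime import datetime


def get_current_datetime(date_format="%Y-%m-%d %H:%M:%S"):
    if not date_format:
        raise ValueError("date_format cannot be empty")
    return datetime.now().strftime(date_format)


# Hypothetical fixed timestamp, so the formatted output is predictable.
fixed_time = datetime(2024, 1, 15, 14, 30, 25)
print(fixed_time.strftime("%Y-%m-%d %H:%M:%S"))  # 2024-01-15 14:30:25
print(fixed_time.strftime("%H:%M"))  # 14:30

# An empty format string triggers the validation error.
try:
    get_current_datetime("")
except ValueError as error:
    print(error)  # date_format cannot be empty
```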
Next Steps
Creating the function is just the first step. Next, you'll need to write a JSON schema that describes the function to Claude, then integrate the tool into your chat system. This approach lets Claude fetch live data and take actions while keeping your code organized and maintainable.
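As a preview, a schema for get_current_datetime might look like this sketch. It assumes the name, description, and input_schema layout that Anthropic's Messages API uses for tool definitions; the variable name and the description wording are illustrative choices, so check the current API documentation before relying on them.

```python
import json

# Hypothetical variable name; the layout is assumed from Anthropic's tool format.
get_current_datetime_schema = {
    # Should match the name your code uses to look up the function.
    "name": "get_current_datetime",
    # Illustrative wording: tells Claude what the tool does and when to use it.
    "description": (
        "Returns the current local date and time as a string. "
        "Use it when the user asks about the current date or time."
    ),
    # JSON Schema describing the function's parameters.
    "input_schema": {
        "type": "object",
        "properties": {
            "date_format": {
                "type": "string",
                "description": (
                    "A non-empty Python strftime format string, such as '%H:%M'. "
                    "Defaults to '%Y-%m-%d %H:%M:%S' if omitted."
                ),
            }
        },
        # Empty because date_format has a default value in the function.
        "required": [],
    },
}

print(json.dumps(get_current_datetime_schema, indent=2))
```

Claude sees this description rather than your Python source, so the same care you put into names and error messages applies here too.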