After you write your tool function, the next step is to create a JSON schema that tells Claude what arguments the function expects and how to use it. Claude never sees the function's code, so this schema is the documentation it reads to decide when and how to call your tool.

Understanding JSON Schema

JSON Schema isn't specific to AI or tool calling. It's a widely used data validation specification that has been around for years. The AI community adopted it because it's a convenient way to describe function parameters and to check that a set of arguments matches that description.

[Figure: JSON schema for a get_weather tool: input_schema is an object with a required string property "location".]
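
To see what validating data against that schema means in practice, here is a minimal sketch. The find_errors helper is hypothetical and handles only the type, properties, and required keywords for objects and strings, so treat it as an illustration rather than a full JSON Schema validator.

```python
# The arguments for get_weather: one required string named "location".
input_schema = {
    "type": "object",
    "properties": {"location": {"type": "string"}},
    "required": ["location"],
}

# Assumption: only the two JSON Schema types used above are supported.
PY_TYPES = {"object": dict, "string": str}


def find_errors(data, schema):
    """Hypothetical helper: list the ways data violates schema."""
    if not isinstance(data, PY_TYPES[schema["type"]]):
        return [f"expected {schema['type']}"]
    errors = []
    # Every name listed in "required" must be present.
    for name in schema.get("required", []):
        if name not in data:
            errors.append(f"missing required property: {name}")
    # Each property that is present is checked against its own sub-schema.
    for name, subschema in schema.get("properties", {}).items():
        if name in data:
            errors += [f"{name}: {e}" for e in find_errors(data[name], subschema)]
    return errors


print(find_errors({"location": "Paris"}, input_schema))  # []
print(find_errors({}, input_schema))  # ['missing required property: location']
print(find_errors({"location": 42}, input_schema))  # ['location: expected string']
```

For real validation, a dedicated library such as the jsonschema package covers far more of the specification than this sketch.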

The complete tool specification has three main parts:

  • name - A clear, descriptive name for your tool (like "get_weather")
  • description - What the tool does, when to use it, and what it returns
  • input_schema - The actual JSON schema describing the function's arguments
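
Put together, the three parts might look like this for get_weather. This is a minimal sketch, and the wording of both descriptions is an assumption made for illustration.

```python
import json

get_weather_schema = {
    # name: the identifier Claude uses when it asks for this tool
    "name": "get_weather",
    # description: assumed wording, kept short for this example
    "description": "Returns the current weather for a given location.",
    # input_schema: the JSON Schema that describes the arguments
    "input_schema": {
        "type": "object",
        "properties": {
            "location": {
                "type": "string",
                "description": "The city to look up.",  # assumed wording
            }
        },
        "required": ["location"],
    },
}

print(list(get_weather_schema))  # ['name', 'description', 'input_schema']

# The specification is plain data, so it serializes directly to JSON.
payload = json.dumps(get_weather_schema, indent=2)
```

Only input_schema is JSON Schema. The name and description fields are the wrapper that turns it into a tool specification.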

Writing Effective Descriptions

Claude relies on your tool description to decide when to use your function, so it's worth writing carefully. Follow these best practices:

  • Aim for 3-4 sentences explaining what the tool does
  • Describe when Claude should use it
  • Explain what kind of data it returns
  • Provide detailed descriptions for each argument

[Figure: Annotated get_weather tool schema with name, description, and an input_schema describing a required location string.]
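
The sketch below contrasts a vague description with one that applies those practices. The tool's behavior (current conditions only, returned as a short text summary) is an assumption, so describe what your own function actually does.

```python
# Too vague: says nothing about when to call the tool or what comes back.
vague_description = "Gets weather."

# Assumed behavior for illustration, with one sentence per purpose.
detailed_description = " ".join([
    "Looks up the current weather for a single location.",  # what it does
    "Use it when the user asks about present conditions in a place.",  # when to use it
    "Do not use it for forecasts or historical weather.",  # when not to use it
    "Returns a short text summary of the temperature and conditions.",  # what it returns
])

get_weather_schema = {
    "name": "get_weather",
    "description": detailed_description,
    "input_schema": {
        "type": "object",
        "properties": {
            "location": {
                "type": "string",
                # The argument gets its own description with a sample value.
                "description": "City and country, for example 'Paris, France'.",
            }
        },
        "required": ["location"],
    },
}
```

Stating what the tool does not cover can be as useful as stating what it does, since it gives Claude a reason to skip the tool for unrelated requests.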

The Easy Way to Generate Schemas

Instead of writing JSON schemas from scratch, you can use Claude itself to generate them. Here's the process:

  1. Copy your tool function code
  2. Go to Claude and ask it to write a JSON schema for tool calling
  3. Include the Anthropic documentation on tool use as context
  4. Let Claude generate a properly formatted schema following best practices

The prompt should be something like: "Write a valid JSON schema spec for the purposes of tool calling for this function. Follow the best practices listed in the attached documentation."

[Figure: A new Claude.ai chat with the prompt and the get_current_datetime function in the message box, and a tool use documentation tab.]
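
If you have several tools, you could assemble that message in code instead of by hand. This is a small sketch: the build_schema_prompt helper and the tag names that separate the sections are assumptions, and the documentation text is a placeholder for content you paste in yourself.

```python
INSTRUCTION = (
    "Write a valid JSON schema spec for the purposes of tool calling "
    "for this function. Follow the best practices listed in the "
    "attached documentation."
)


def build_schema_prompt(function_source, documentation):
    """Hypothetical helper: combine the instruction, code, and docs."""
    # Assumption: the tag names are arbitrary labels for each section.
    return (
        f"{INSTRUCTION}\n\n"
        f"<function>\n{function_source}\n</function>\n\n"
        f"<documentation>\n{documentation}\n</documentation>"
    )


function_source = '''def get_current_datetime(date_format="%Y-%m-%d %H:%M:%S"):
    if not date_format:
        raise ValueError("date_format cannot be empty")
    return datetime.now().strftime(date_format)'''

# Placeholder: replace with the text of the tool use documentation.
prompt = build_schema_prompt(function_source, "PASTE TOOL USE DOCS HERE")
print(prompt)
```

Read through the generated schema before using it, since the argument names must match your function's parameters exactly.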

Implementing the Schema in Code

Once Claude generates your schema, copy it into your code file. Here's a good naming pattern to follow:

python
from datetime import datetime

def get_current_datetime(date_format="%Y-%m-%d %H:%M:%S"):
    # Reject an empty format instead of returning an empty string
    if not date_format:
        raise ValueError("date_format cannot be empty")
    return datetime.now().strftime(date_format)

# The schema variable is named after the function it describes
get_current_datetime_schema = {
    "name": "get_current_datetime",
    "description": "Returns the current date and time formatted according to the specified format",
    "input_schema": {
        "type": "object",
        "properties": {
            "date_format": {
                "type": "string",
                "description": "A string specifying the format of the returned datetime. Uses Python's strftime format codes.",
                # Documents the default; the function signature is what applies it
                "default": "%Y-%m-%d %H:%M:%S"
            }
        },
        # Empty because date_format is optional
        "required": []
    }
}

Define each function_name and place a function_name_schema variable right after it. This keeps your schemas organized and easy to match with their functions.
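
Keeping the pair together also makes it easy to check that the two stay in sync. In this sketch, schema_matches is a hypothetical helper that assumes the function has no *args or **kwargs, and the schema is trimmed to the fields the check reads.

```python
import inspect
from datetime import datetime


def get_current_datetime(date_format="%Y-%m-%d %H:%M:%S"):
    if not date_format:
        raise ValueError("date_format cannot be empty")
    return datetime.now().strftime(date_format)


# Trimmed copy of the schema: descriptions are left out for brevity.
get_current_datetime_schema = {
    "name": "get_current_datetime",
    "input_schema": {
        "type": "object",
        "properties": {"date_format": {"type": "string"}},
        "required": [],
    },
}


def schema_matches(func, schema):
    """Hypothetical helper: compare a schema with a function signature."""
    # Assumption: func takes no *args or **kwargs.
    params = inspect.signature(func).parameters
    input_schema = schema["input_schema"]
    # Parameters without a default value should be listed as required.
    no_default = {
        name for name, param in params.items()
        if param.default is inspect.Parameter.empty
    }
    return (
        schema["name"] == func.__name__
        and set(input_schema["properties"]) == set(params)
        and set(input_schema.get("required", [])) == no_default
    )


print(schema_matches(get_current_datetime, get_current_datetime_schema))  # True
```

A check like this in a unit test would catch a renamed parameter whose schema was never updated.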

Adding Type Safety

For better type checking, import and use the ToolParam type from the Anthropic library:

python
from anthropic.types import ToolParam

get_current_datetime_schema = ToolParam({
    "name": "get_current_datetime",
    "description": "Returns the current date and time formatted according to the specified format",
    # ... rest of schema (input_schema, unchanged from the previous example)
})

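ToolParam isn't required for the tool to work. It's a TypedDict, so it doesn't validate anything at runtime, but it lets your editor or static type checker flag mistakes such as a missing or misspelled field before you pass the schema to Claude's API.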
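
The sketch below shows how this kind of type behaves when the code runs. ToolSpec is a hypothetical, simplified stand-in built with Python's TypedDict, not the library's actual ToolParam definition, and it assumes Python 3.9 or later.

```python
from typing import TypedDict


class RequiredToolFields(TypedDict):
    # Assumption: these two fields are mandatory in this stand-in.
    name: str
    input_schema: dict


class ToolSpec(RequiredToolFields, total=False):
    """Hypothetical stand-in for ToolParam."""
    description: str  # optional because of total=False


# A static type checker would report the missing input_schema key here,
# but nothing is raised when the line runs.
incomplete = ToolSpec({"name": "get_current_datetime"})

print(type(incomplete) is dict)  # True
missing = sorted(ToolSpec.__required_keys__ - set(incomplete))
print(missing)  # ['input_schema']
```

Because the result is an ordinary dict, the benefit comes from running a type checker such as mypy or Pyright over your code.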