Once the core tool-handling infrastructure is in place, adding more tools to your Claude implementation is straightforward. This tutorial shows how to integrate additional tools by following a simple, repeatable pattern.

We need three tools, described below: one to get the current date and time, one to add a duration to a date and time, and one to set a reminder.

The Tools We're Adding

We need three main capabilities for our reminder system:

  • Get the current date and time - Claude needs a way to look up the current date and time
  • Add a duration to a date and time - Claude can make mistakes in date arithmetic, so the calculation is delegated to code
  • Set a reminder - Claude needs a way to actually create the reminder

The good news is that most of the implementation work is already done. The add_duration_to_datetime and set_reminder functions are provided, along with their corresponding schemas.
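The provided functions are not reproduced here, so the following is a minimal sketch of the two functions. The output formats are chosen to match the results shown later in this tutorial.

```python
import calendar
from datetime import datetime, timedelta


def add_duration_to_datetime(datetime_str, duration, unit="days", input_format="%Y-%m-%d"):
    if unit not in ("seconds", "minutes", "hours", "days", "weeks", "months"):
        raise ValueError(f"Unsupported unit: {unit}")
    start = datetime.strptime(datetime_str, input_format)
    if unit == "months":
        month_index = start.month - 1 + int(duration)
        year = start.year + month_index // 12
        month = month_index % 12 + 1
        day = min(start.day, calendar.monthrange(year, month)[1])
        result = start.replace(year=year, month=month, day=day)
    else:
        result = start + timedelta(**{unit: duration})
    # Return a readable string that Claude can use in its next step.
    return result.strftime("%A, %B %d, %Y %I:%M:%S %p")


# This version only prints the reminder instead of scheduling it.
def set_reminder(content, timestamp):
    print(f"Setting the following reminder for {timestamp}: {content}")


print(add_duration_to_datetime("2050-01-01", 177))
# Monday, June 27, 2050 12:00:00 AM
```

Months are handled apart from the other units because timedelta has no such unit: their length varies, so they need separate calendar logic.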

Adding Tools to the Conversation

First, update the run_conversation function to include the new tool schemas in the tools list:

```python
response = chat(messages, tools=[
    get_current_datetime_schema,
    add_duration_to_datetime_schema,
    set_reminder_schema
])
```

This tells Claude which three tools it can call during the conversation.
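To make the contents of that list concrete, here is a rough sketch of the three schemas. Each tool definition has a name, a description, and an input_schema written in JSON Schema.

```python
get_current_datetime_schema = {
    "name": "get_current_datetime",
    "description": "Returns the current date and time.",
    "input_schema": {
        "type": "object",
        "properties": {
            "date_format": {"type": "string", "description": "Format string for the result. Defaults to %Y-%m-%d %H:%M:%S."},
        },
    },
}

add_duration_to_datetime_schema = {
    "name": "add_duration_to_datetime",
    "description": "Adds a duration to a date and returns the resulting date.",
    "input_schema": {
        "type": "object",
        "properties": {
            "datetime_str": {"type": "string", "description": "Start date as YYYY-MM-DD."},
            "duration": {"type": "number", "description": "Amount of time to add."},
            "unit": {"type": "string", "enum": ["seconds", "minutes", "hours", "days", "weeks", "months"]},
        },
        "required": ["datetime_str", "duration"],
    },
}

set_reminder_schema = {
    "name": "set_reminder",
    "description": "Sets a reminder with the given text at the given time.",
    "input_schema": {
        "type": "object",
        "properties": {
            "content": {"type": "string", "description": "Text of the reminder."},
            "timestamp": {"type": "string", "description": "ISO 8601 date and time."},
        },
        "required": ["content", "timestamp"],
    },
}

# The same list that run_conversation passes to chat.
tools = [
    get_current_datetime_schema,
    add_duration_to_datetime_schema,
    set_reminder_schema,
]
tool_names = [tool["name"] for tool in tools]
print(tool_names)
```

Claude sees only these schemas, not the Python functions, so each name is the value it sends back when it requests that tool.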

Updating the Tool Router

Next, modify the run_tool function to handle the new tool calls by adding an elif case for each new tool:

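```python
def run_tool(tool_name, tool_input):
    # tool_input is a dict, unpacked into the function's keyword arguments
    if tool_name == "get_current_datetime":
        return get_current_datetime(**tool_input)
    elif tool_name == "add_duration_to_datetime":
        return add_duration_to_datetime(**tool_input)
    elif tool_name == "set_reminder":
        return set_reminder(**tool_input)
    else:
        # Fail loudly instead of silently returning None
        raise ValueError(f"Unknown tool: {tool_name}")
```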

The pattern is simple: check the tool name, call the corresponding function with the provided input, and return the result.
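The value the router returns still has to go back to Claude as a tool_result block. One possible way to do this is sketched here, with a single stub tool to keep it short. The helper build_tool_result, the stub's parameters, and the example IDs are hypothetical, and plain dicts stand in for the SDK's block objects.

```python
import json


# Stub tool with assumed parameter names.
def set_reminder(content, timestamp):
    return f"Reminder set for {timestamp}: {content}"


def run_tool(tool_name, tool_input):
    if tool_name == "set_reminder":
        # {"content": ..., "timestamp": ...} becomes keyword arguments.
        return set_reminder(**tool_input)
    raise ValueError(f"Unknown tool: {tool_name}")


# Hypothetical helper: runs one tool_use block and wraps the outcome.
def build_tool_result(tool_use):
    try:
        content = json.dumps(run_tool(tool_use["name"], tool_use["input"]))
        is_error = False
    except Exception as error:
        # Report the failure to Claude instead of ending the conversation.
        content = f"Error: {error}"
        is_error = True
    return {
        "type": "tool_result",
        "tool_use_id": tool_use["id"],  # links the result to its request
        "content": content,
        "is_error": is_error,
    }


ok = build_tool_result({
    "id": "call_1",  # hypothetical ID
    "name": "set_reminder",
    "input": {"content": "Dentist", "timestamp": "2050-01-02T09:00:00"},
})
failed = build_tool_result({"id": "call_2", "name": "missing_tool", "input": {}})
print(ok)
print(failed)
```

Because the input is unpacked with **, the property names in each schema must match the function's parameter names; a mismatch raises a TypeError, which this sketch reports as an error result.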

Testing Multiple Tool Usage

To test the system, try a request that requires multiple tools: "Set a reminder for my doctor's appointment. It's 177 days after Jan 1st, 2050."

This request requires Claude to complete two steps in order, because the second depends on the result of the first:

  1. Calculate the date (using add_duration_to_datetime)
  2. Set the reminder (using set_reminder)
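It helps to know the expected answer before running the test. This small check does the same two steps by hand with the standard library only; the variable names are illustrative.

```python
from datetime import datetime, timedelta

# Step 1: the date calculation.
start = datetime(2050, 1, 1)
target = start + timedelta(days=177)

# Step 2: the timestamp that the reminder should use.
timestamp = target.isoformat()
print(timestamp)  # 2050-06-27T00:00:00
```

As a sanity check, January 1 is day 1 of the year, so 177 days later is day 178. January through May of 2050 contain 151 days, which leaves 178 - 151 = 27, or June 27.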

In the notebook output, set_reminder prints "Setting the following reminder for 2050-06-27T00:00:00: Doctor's appointment".

Claude first explains what it needs to do, then makes the tool calls in sequence: it obtains June 27, 2050 as the target date, then sets the reminder for that date.
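This sequencing comes from a loop that keeps calling Claude until it stops asking for tools. The following is a simplified sketch of such a loop, not the exact run_conversation from this tutorial. A scripted chat function with made-up replies replaces the real API call so it runs offline, and the tool parameters and IDs are assumptions.

```python
from datetime import datetime, timedelta


# Simplified tools with assumed parameter names.
def run_tool(tool_name, tool_input):
    if tool_name == "add_duration_to_datetime":
        start = datetime.fromisoformat(tool_input["datetime_str"])
        return (start + timedelta(days=tool_input["duration"])).isoformat()
    elif tool_name == "set_reminder":
        return f"Reminder set for {tool_input['timestamp']}"
    raise ValueError(f"Unknown tool: {tool_name}")


# Hypothetical scripted replies standing in for Claude's responses.
replies = iter([
    {"stop_reason": "tool_use", "content": [
        {"type": "text", "text": "First I will calculate the date."},
        {"type": "tool_use", "id": "call_1", "name": "add_duration_to_datetime",
         "input": {"datetime_str": "2050-01-01", "duration": 177}},
    ]},
    {"stop_reason": "tool_use", "content": [
        {"type": "text", "text": "Now I will set the reminder."},
        {"type": "tool_use", "id": "call_2", "name": "set_reminder",
         "input": {"content": "Doctor's appointment", "timestamp": "2050-06-27T00:00:00"}},
    ]},
    {"stop_reason": "end_turn", "content": [
        {"type": "text", "text": "Your reminder is set."},
    ]},
])


def chat(messages):
    # Ignores the history and returns the next scripted reply.
    return next(replies)


def run_conversation(messages):
    while True:
        response = chat(messages)
        messages.append({"role": "assistant", "content": response["content"]})
        # Stop once the reply no longer requests a tool.
        if response["stop_reason"] != "tool_use":
            return messages
        # Run every requested tool and return the results in one user message.
        results = [
            {
                "type": "tool_result",
                "tool_use_id": block["id"],
                "content": run_tool(block["name"], block["input"]),
            }
            for block in response["content"]
            if block["type"] == "tool_use"
        ]
        messages.append({"role": "user", "content": results})


history = run_conversation([{"role": "user", "content": "Set my reminder."}])
print([message["role"] for message in history])
```

The loop contains no tool-specific logic, which is why adding a tool does not require changing it beyond the tools list.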

Understanding the Message Flow

When you examine the conversation history, you'll see the complete message structure:

  • A user message with the request
  • An assistant message containing both text and tool use blocks
  • Tool result messages, sent back with the user role
  • Follow-up assistant messages

In this run, each assistant message that requests a tool pairs a TextBlock with a ToolUseBlock, and the tool result for the date calculation is "Monday, June 27, 2050 12:00:00 AM".

This shows that Claude can include multiple blocks in a single message, combining explanatory text with tool use requests.
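Since one message can mix block types, code that reads the history should look at each block's type rather than assume the content is plain text. A minimal sketch follows, using dicts in place of TextBlock and ToolUseBlock objects. The helper summarize, the message text, the ID, and the tool input are hypothetical.

```python
# Hypothetical excerpt of a conversation history.
messages = [
    {"role": "user", "content": "Set a reminder 177 days after Jan 1st, 2050."},
    {"role": "assistant", "content": [
        {"type": "text", "text": "I will calculate the date first."},
        {"type": "tool_use", "id": "call_1", "name": "add_duration_to_datetime",
         "input": {"datetime_str": "2050-01-01", "duration": 177}},
    ]},
    {"role": "user", "content": [
        {"type": "tool_result", "tool_use_id": "call_1",
         "content": "Monday, June 27, 2050 12:00:00 AM"},
    ]},
]


# Hypothetical helper: lists each message's role and block types.
def summarize(messages):
    summary = []
    for message in messages:
        content = message["content"]
        # A plain string is shorthand for a single text block.
        if isinstance(content, str):
            block_types = ["text"]
        else:
            block_types = [block["type"] for block in content]
        summary.append((message["role"], block_types))
    return summary


for role, block_types in summarize(messages):
    print(role, block_types)
# user ['text']
# assistant ['text', 'tool_use']
# user ['tool_result']
```

The tool_use_id in the last message repeats the id of the tool_use block, which is how a result is matched to the request that produced it.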

The Simple Pattern for Adding Tools

Once you have the core tool infrastructure, adding new tools follows this pattern:

  1. Create the tool function implementation
  2. Define the tool schema
  3. Add the schema to the tools list in run_conversation
  4. Add a case for the tool in run_tool
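As an illustration, these four steps might look as follows for a hypothetical fourth tool, get_day_of_week, which is not part of this tutorial's code. Its name, parameter, and description are assumptions, and the existing tools are omitted to keep the sketch short.

```python
from datetime import date


# Step 1: implement the (hypothetical) tool function.
def get_day_of_week(date_str):
    return date.fromisoformat(date_str).strftime("%A")


# Step 2: define its schema; property names mirror the function's parameters.
get_day_of_week_schema = {
    "name": "get_day_of_week",
    "description": "Returns the weekday name for a date.",
    "input_schema": {
        "type": "object",
        "properties": {
            "date_str": {"type": "string", "description": "Date as YYYY-MM-DD."},
        },
        "required": ["date_str"],
    },
}

# Step 3: add the schema to the tools list (existing schemas omitted here).
tools = [get_day_of_week_schema]


# Step 4: add a case to the router (existing cases omitted here).
def run_tool(tool_name, tool_input):
    if tool_name == "get_day_of_week":
        return get_day_of_week(**tool_input)
    raise ValueError(f"Unknown tool: {tool_name}")


print(run_tool("get_day_of_week", {"date_str": "2050-06-27"}))  # Monday
```

Steps 3 and 4 must stay in sync: a schema without a router case gives Claude a tool that cannot run, and a router case without a schema is never offered to Claude.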

This modular approach lets you expand your AI assistant's capabilities without restructuring existing code. Each new tool reuses the same conversation flow and tool-handling logic.