When building AI-powered applications, you'll often need to choose between two architectural approaches: workflows and agents. Each has distinct advantages and trade-offs, so the right choice depends on the problem you are solving.

[Figure: Side-by-side comparison of workflows and agents, with a summary, benefits and downsides for each, described below.]

What Are Workflows?

A workflow is a predefined series of calls to Claude designed to solve a known problem or set of problems. You use a workflow when you can picture the flow of steps ahead of time, meaning you know the exact sequence needed to complete the task.

Think of a workflow as breaking a big task into much smaller, more specific subtasks. Each step focuses on a single area, which lets Claude work more precisely.
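
Here is a minimal sketch of that idea, assuming a three-step summarization task. The prompt templates, run_workflow, and fake_model are hypothetical names used for illustration; in a real application, call_model would wrap a request to Claude.

```python
from typing import Callable

# Assumption: any function that sends one prompt to Claude and returns text.
CallModel = Callable[[str], str]

# Hypothetical prompts. The steps and their order are fixed in advance.
STEPS = [
    "Extract the key facts from this text:\n{text}",
    "Summarize these facts in one paragraph:\n{text}",
    "Rewrite this summary for a non-technical reader:\n{text}",
]


def run_workflow(call_model: CallModel, text: str) -> str:
    """Run every step in order, feeding each output into the next prompt."""
    for template in STEPS:
        text = call_model(template.format(text=text))
    return text


prompts_sent: list[str] = []


def fake_model(prompt: str) -> str:
    """Hypothetical stand-in for Claude: records the prompt, returns a label."""
    prompts_sent.append(prompt)
    return f"output {len(prompts_sent)}"


result = run_workflow(fake_model, "Quarterly report text")
print(result)  # output 3
```

The code decides what happens next. Claude only fills in each step.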

What Are Agents?

With an agent, Claude gets a set of basic tools and is expected to formulate its own plan for using them to complete a task. Unlike with a workflow, you don't know in advance exactly which tasks users will provide, so the system needs to be more adaptive.

Agents can work out how to handle a wide variety of challenges by combining tools in unexpected ways.
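
One common way to build this is a loop in which the model picks the next action until it decides it is done. The sketch below assumes a simplified action format that is not Claude's actual API format. The two tools, run_agent, max_steps, and fake_choose_action are hypothetical.

```python
from typing import Any, Callable

# Hypothetical basic tools the agent may combine in any order.
TOOLS: dict[str, Callable[..., Any]] = {
    "add": lambda a, b: a + b,
    "multiply": lambda a, b: a * b,
}


def run_agent(
    choose_action: Callable[[list[dict]], dict], task: str, max_steps: int = 10
) -> str:
    """Let the model pick tools until it returns a final answer."""
    history: list[dict] = [{"role": "user", "content": task}]
    for _ in range(max_steps):
        # Assumption: the action is either a "tool" request or a "final" answer.
        action = choose_action(history)
        if action["type"] == "final":
            return action["text"]
        output = TOOLS[action["name"]](**action["args"])
        history.append({"role": "tool", "name": action["name"], "content": output})
    raise RuntimeError("Agent did not finish within max_steps")


def fake_choose_action(history: list[dict]) -> dict:
    """Hypothetical stand-in for Claude, scripted to compute (2 + 3) * 4."""
    last = history[-1]
    if last["role"] == "user":
        return {"type": "tool", "name": "add", "args": {"a": 2, "b": 3}}
    if last["name"] == "add":
        args = {"a": last["content"], "b": 4}
        return {"type": "tool", "name": "multiply", "args": args}
    return {"type": "final", "text": str(last["content"])}


print(run_agent(fake_choose_action, "What is (2 + 3) * 4?"))  # 20
```

Nothing in run_agent fixes the order of the tool calls; the model chooses it at run time. The step limit guards against an agent that never finishes.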

Benefits of Workflows

  • Claude can focus on one subtask at a time, generally leading to higher accuracy
  • Far easier to evaluate and test, since you know exactly which steps will run
  • More predictable and reliable execution
  • Better suited for solving specific, well-defined problems
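
To see why testing is easier, consider scoring a single step on its own. This is a rough sketch that assumes a ticket-classification step; the labels, test cases, classify_ticket, step_accuracy, and fake_model are all made up for illustration.

```python
from typing import Callable


def classify_ticket(call_model: Callable[[str], str], ticket: str) -> str:
    """One hypothetical workflow step with a known input and output."""
    prompt = f"Answer 'billing' or 'technical' for this ticket:\n{ticket}"
    return call_model(prompt).strip().lower()


def step_accuracy(
    call_model: Callable[[str], str], cases: list[tuple[str, str]]
) -> float:
    """Return the fraction of cases where the step gives the expected label."""
    correct = sum(
        classify_ticket(call_model, ticket) == expected for ticket, expected in cases
    )
    return correct / len(cases)


def fake_model(prompt: str) -> str:
    """Hypothetical stand-in for Claude that uses a keyword rule."""
    return "Billing" if "charged" in prompt else "Technical"


# Made-up (ticket, expected label) pairs.
CASES = [
    ("I was charged twice this month", "billing"),
    ("The app crashes on launch", "technical"),
]

print(step_accuracy(fake_model, CASES))  # 1.0
```

Because the step has a known input and a known expected output, a low score points directly at the prompt that needs work.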

Benefits of Agents

  • Allow for a more flexible user experience
  • Far more flexible at completing tasks, since Claude can combine tools in unexpected ways to handle a wide variety of requests
  • Can handle novel situations that weren't anticipated during development
  • Can ask users for additional input when needed
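
One possible way to let an agent ask for input is to treat the question as just another tool. In this sketch, the tool names ask_user and book_table and the run_tool helper are hypothetical, and the user's reply is simulated.

```python
from typing import Callable


def run_tool(
    name: str, args: dict, prompt_user: Callable[[str], str] = input
) -> str:
    """Execute one tool request from the agent and return its result as text."""
    if name == "ask_user":
        # Hypothetical tool: the user's reply becomes the tool result.
        return prompt_user(args["question"])
    if name == "book_table":
        # Hypothetical tool: a real version would call a booking service.
        return f"Booked a table for {args['guests']}"
    raise ValueError(f"Unknown tool: {name}")


# Simulate an agent that notices a missing detail and asks before acting.
guests = run_tool("ask_user", {"question": "How many guests?"}, lambda q: "4")
print(run_tool("book_table", {"guests": guests}))  # Booked a table for 4
```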

Downsides of Workflows

  • Far less flexible, since each workflow is dedicated to a specific type of task
  • Generally a more constrained user experience, since you need to know the exact inputs to the flow
  • Require more upfront planning and design work

Downsides of Agents

  • Lower task success rate than workflows
  • Harder to instrument, test, and evaluate, since you often don't know which series of steps an agent will execute
  • Less predictable behavior
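
The testing difficulty can be illustrated with two runs that solve the same task by different routes. One common response, sketched here, is to record every tool call and grade the final result rather than the path. The tools, the traced helper, and both scripted runs are hypothetical.

```python
from typing import Any, Callable

Tools = dict[str, Callable[..., Any]]

# Hypothetical tools.
TOOLS: Tools = {"add": lambda a, b: a + b, "multiply": lambda a, b: a * b}


def traced(tools: Tools, trace: list[tuple]) -> Tools:
    """Wrap each tool so every call is appended to trace."""

    def wrap(name: str, fn: Callable[..., Any]) -> Callable[..., Any]:
        def wrapper(**kwargs: Any) -> Any:
            output = fn(**kwargs)
            trace.append((name, kwargs, output))
            return output

        return wrapper

    return {name: wrap(name, fn) for name, fn in tools.items()}


# Two scripted stand-ins for agent runs on the task "double 7".
def run_a(tools: Tools) -> int:
    return tools["multiply"](a=7, b=2)


def run_b(tools: Tools) -> int:
    return tools["add"](a=7, b=7)


for run in (run_a, run_b):
    trace: list[tuple] = []
    passed = run(traced(TOOLS, trace)) == 14  # grade the outcome, not the path
    print(passed, [name for name, _, _ in trace])
# True ['multiply']
# True ['add']
```

A test that insisted on one exact sequence of tool calls would fail one of these correct runs.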

When to Use Each Approach

Your primary goal as an engineer is to solve problems reliably. Users probably don't care that you've built a fancy agent; they want a product that works consistently.

The general recommendation is to implement workflows wherever possible and resort to agents only when they are truly required. Workflows provide the reliability and predictability that most production applications need, while agents offer flexibility for scenarios where the exact requirements can't be determined in advance.

Consider workflows when you have well-defined processes. Consider agents when you need to handle unpredictable, varied user requests that require creative problem-solving.
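
If an application receives both kinds of request, one way to apply this advice is to try a matching workflow first and fall back to an agent. This is only a sketch: the request categories, handle_request, fake_classify, and fake_agent are hypothetical placeholders.

```python
from typing import Callable

# Hypothetical workflows for well-defined request types (stubbed out here).
WORKFLOWS: dict[str, Callable[[str], str]] = {
    "refund": lambda request: "handled by refund workflow",
    "password_reset": lambda request: "handled by password reset workflow",
}


def handle_request(
    request: str,
    classify: Callable[[str], str],
    run_agent: Callable[[str], str],
) -> str:
    """Prefer a matching workflow; use the agent only when none applies."""
    workflow = WORKFLOWS.get(classify(request))
    if workflow is not None:
        return workflow(request)
    return run_agent(request)


def fake_classify(request: str) -> str:
    """Hypothetical keyword classifier; a real one might be a call to Claude."""
    if "refund" in request:
        return "refund"
    if "password" in request:
        return "password_reset"
    return "other"


def fake_agent(request: str) -> str:
    """Hypothetical stand-in for an agent loop."""
    return "handled by agent"


print(handle_request("I need a refund", fake_classify, fake_agent))
# handled by refund workflow
print(handle_request("Plan my team offsite", fake_classify, fake_agent))
# handled by agent
```

Common requests take the predictable, testable path, and the agent only sees the ones no workflow covers.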